# Changelog

## 0.3.358

- Updated to parity with Claude Code v2.1.358

## 0.3.357

- Updated to parity with Claude Code v2.1.357

## 0.3.356

- Updated to parity with Claude Code v2.1.356

## 0.3.355

- Updated to parity with Claude Code v2.1.355

## 0.3.354

- Added `stoppedByMessage` to Grep and Glob output, set when a new message stops the search; `timedOut` is now also `true` for an interrupted search
- Fixed structured output reporting success when the content filter stopped the reply (regression in 0.3.353)
- Fixed `query()` ending before a newly woken background subagent could report, which lost the subagent's answer
- Fixed `query()` with a string prompt stopping background subagents and workflows after 10 minutes while a scheduled wakeup was pending (queries with `hooks` or SDK MCP servers keep that limit)
- Fixed `outputFormat` returning no `structured_output` when `agent` names an agent with a `tools` list
- Fixed `forkSession` dropping skill instructions and the active `/goal` when `upToMessageId` is the output of `/compact`
- Fixed prompt cache misses caused by a chart hint in the system prompt that appeared and disappeared between restarts
- Fixed `promptSuggestions` requesting the previous reply's suggestion again after an interrupted turn
- Fixed `/fast on` after `setModel()` reporting a model switch but staying on the picked model at standard speed
- Fixed `@`-mentions and `ultrathink` being ignored in all but the last of several queued messages when one of them was sent as content blocks, for example with an image
- Reverted letting `SubagentStop` hooks block structured output or read it in `last_assistant_message` (added in 0.3.353); use a `PreToolUse` hook on `StructuredOutput` instead
- Changed sessions on Google Cloud's Agent Platform that pass `fastMode` in `settings` to run fast on Opus 5.6, the new default, and bill at the fast mode price
- Changed `persistSession: false` to remove a background task's `output_file` when the Claude Code process exits normally; read the file before the session ends
- Updated to parity with Claude Code v2.1.354
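
Because `timedOut` now also covers interrupted searches, a host that wants to tell the cases apart would likely check `stoppedByMessage` first. This is a minimal sketch: the `SearchOutput` type, the `classifySearch` helper and its labels are hypothetical, and both fields are optional booleans.

```typescript
// Subset of Grep output; both fields are optional booleans.
interface SearchOutput {
  timedOut?: boolean;
  stoppedByMessage?: boolean;
}

type SearchOutcome = 'complete' | 'stopped-by-message' | 'cut-short';

// Hypothetical helper: checks the more specific flag before the broader one.
function classifySearch(output: SearchOutput): SearchOutcome {
  if (output.stoppedByMessage) return 'stopped-by-message';
  // On its own, timedOut can mean a timeout or an interruption.
  if (output.timedOut) return 'cut-short';
  return 'complete';
}
```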

## 0.3.353

- Added an optional `openBlockers` field to the TaskUpdate tool's `tool_use_result`: with agent teams on, the IDs of unfinished tasks that block the task it assigned or started
- Added `tool_use_result` to the result of a subagent that another subagent started
- Fixed `result` being empty when a reply switched to a fallback model partway through
- Fixed every turn failing with a 400 error when `systemPrompt` or the main agent's `prompt` was only whitespace
- Fixed MCP tool calls to HTTP servers failing when only the server's notification stream had dropped
- Fixed `setMcpServers()` leaving stale tools behind: those of an SDK MCP server that was removed and added again while servers were still connecting, and those of a removed `alwaysLoad` server
- Fixed Claude being told that the user refused its tool calls when a `PreToolUse` callback couldn't run because the app had closed Claude Code's input
- Fixed Claude being told that a tool result was missing when a prompt was sent after a `PreToolUse` hook deferred a new tool call; the call now gets a `tool_result` saying it wasn't run
- Fixed `SubagentStop` hooks being unable to block a subagent that reports through `SubagentHandback`; they can now block it up to `CLAUDE_CODE_STOP_HOOK_BLOCK_CAP` times, and `last_assistant_message` now holds that report
- Fixed `interrupt()` not ending two kinds of call: a running Bash command after a message had interrupted the turn, and an MCP tool call waiting for its server to restart
- Fixed the `anthropic-user-profile-id` custom header having no effect on Amazon Bedrock for Sonnet 4.5, Opus 4.5 and Opus 4.6
- Fixed `resolveSettings()` listing project settings as in effect when Claude Code ignores them
- Changed `auto` permission mode, on every provider, to show Claude the block rules from settings and `disallowedTools` patterns, so Claude runs into them less often
- Updated to parity with Claude Code v2.1.353
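
Since `openBlockers` is optional, a host reading it has to handle both a missing field and an empty list. A small sketch, assuming the IDs are strings; `TaskUpdateResult` and `describeBlockers` are hypothetical names.

```typescript
// Hypothetical subset of the TaskUpdate tool_use_result; string IDs are an assumption.
interface TaskUpdateResult {
  openBlockers?: string[];
}

// Hypothetical helper: returns a status line, or null when no blockers are listed.
function describeBlockers(result: TaskUpdateResult): string | null {
  const blockers = result.openBlockers ?? [];
  if (blockers.length === 0) return null;
  return `Blocked by: ${blockers.join(', ')}`;
}
```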

## 0.3.352

- Added `code: 'SESSION_NOT_FOUND'` to the errors that `renameSession()`, `tagSession()` and `deleteSession()` throw for a session that was not found
- Added `id` to each category in `/context`'s structured usage, so a host can find a row without matching its display name
- Added fast mode on Claude Models on Google Cloud (Anthropic managed): sessions that pass `fastMode` in `settings` now run fast at the fast mode price; on Fable, only if they start or resume on it
- Fixed `result` holding only the last text block of Claude's final reply, or nothing when the reply ended in thinking
- Fixed resumed sessions losing their earlier conversation, for example after an empty message or a background job's report
- Fixed turns failing with "This model does not support assistant message prefill" when a user message with `content: []` followed a reply; it is now sent as "(no content)", like an empty string
- Fixed background subagents whose command or Monitor had finished not resuming until the main conversation's first turn ended
- Fixed subagents being told the user refused their tool calls when Claude stopped them with `TaskStop` or the system stopped them, such as when the `maxBudgetUsd` limit was reached
- Fixed the user being signed out when a host ended the Claude Code process right after its first control response while a login token refresh was still in progress
- Changed `setMcpServers()` to refuse an MCP server whose `type` is empty or null, with a clear error
- Changed `/code-review`, on Opus 5.5 and Fable below max effort, to look for missed bugs and hide minor findings; `--include-nits` or `--include-pre-existing` shows them
- Changed `subscriptionType` in the account info to "Claude subscription", instead of "Claude API", for a subscription login whose plan is unknown
- Updated to parity with Claude Code v2.1.352
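
The new `code: 'SESSION_NOT_FOUND'` lets callers detect a missing session without matching error text. The sketch below shows one way to use it; `isSessionNotFound` and `deleteIfPresent` are hypothetical helpers, and the `remove` callback is a stand-in for a call such as `deleteSession()`, whose signature is assumed here.

```typescript
// Hypothetical check: reads the error's code instead of its message.
function isSessionNotFound(err: unknown): boolean {
  return (
    typeof err === 'object' &&
    err !== null &&
    (err as { code?: unknown }).code === 'SESSION_NOT_FOUND'
  );
}

// Hypothetical wrapper; the shape of `remove` is an assumption.
// Resolves to false when the session was already gone and rethrows other errors.
async function deleteIfPresent(
  remove: (sessionId: string) => Promise<void>,
  sessionId: string,
): Promise<boolean> {
  try {
    await remove(sessionId);
    return true;
  } catch (err) {
    if (isSessionNotFound(err)) return false;
    throw err;
  }
}
```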

## 0.3.351

- Updated to parity with Claude Code v2.1.351

## 0.3.350

- Updated to parity with Claude Code v2.1.350

## 0.3.349

- Fixed `setMcpServers()` ending the session or reporting an internal error for a server with an invalid `command`, `args` or remote `url`; that server now gets a clear entry in `errors`
- Fixed `setMcpServers()` failing to start a stdio MCP server whose config leaves out `args`
- Fixed `forkSession()` copies losing earlier messages after a very long message
- Fixed sessions resumed with the `forkSession` option taking over the original session's `/goal` while the original was still open in another process; the copy now leaves the goal with the original
- Fixed a skill with `context: fork` returning "Skill execution completed" or "Command completed" in place of its last text when a tool call, a hook or an empty reply ended its run
- Fixed an `interrupt()` made just before `close()` at session start being dropped when the session used `mcpServers`, `settingsDelivery: 'initialize'` or an `onFailure: 'block'` hook
- Fixed `readMcpResource()` leaving out the `_meta.ui` that a server declares only in `resources/list`
- Fixed sandboxed Monitor tool commands always needing permission when `sandbox.autoAllowBashIfSandboxed` is on. They now follow Bash's permission rules, and can still ask in a few cases
- Changed `query()`, `startup()` and `prewarm()` to copy the options a session is sent, such as `mcpServers`, `agents`, settings and tool lists: later changes to those objects are not sent
- Changed `query()` to start no Claude Code process when `options.abortController` is already aborted; the query fails with the usual `AbortError`
- Changed a session that the SDK refuses, for example because Claude Code is too old, to stop its process at once on macOS and Linux, and to abort `SpawnOptions.signal`
- Changed sessions with `CLAUDE_CONFIG_DIR` set and `settingSources` without `'user'` to refuse messages from another config directory's sessions, unless `settings` has `crossSessionInbound: 'accept'`
- Changed a tool call that a `PreToolUse` hook defers to be refused if it arrives in a non-streamed response (for example, after a failed stream) that holds other calls too; Claude is told to retry it alone
- Changed commands that start with a long `sleep` to run instead of being blocked, and to move to the background at their timeout instead of being stopped
- Changed `promptSuggestions` to send fewer suggestions after 8 turns in a row with no action by the user. To get one after each turn, set `CLAUDE_CODE_ENABLE_PROMPT_SUGGESTION=true`
- Changed AskUserQuestion answers marked `replied_in_chat`: Claude is told to wait for the user's message, and auto mode ignores the picks made on the card until it arrives
- Updated to parity with Claude Code v2.1.349
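
To illustrate the effect of options now being copied, here is a minimal sketch. `SessionOptions` and `snapshotOptions` are hypothetical stand-ins that model the observable behavior, not the SDK's own copy step.

```typescript
// Hypothetical subset of the options a session is sent.
interface SessionOptions {
  disallowedTools: string[];
}

// Hypothetical stand-in for the copy taken when the session is created.
function snapshotOptions(source: SessionOptions): SessionOptions {
  return { disallowedTools: [...source.disallowedTools] };
}

const hostOptions: SessionOptions = { disallowedTools: ['Bash'] };
const sentOptions = snapshotOptions(hostOptions);

// Changing the host's object afterwards does not affect the copy.
hostOptions.disallowedTools.push('WebFetch');
console.log(sentOptions.disallowedTools.join(',')); // prints "Bash"
```

In practice, finish building the options before passing them to `query()`, `startup()` or `prewarm()`.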

## 0.3.348

- Added `attachments` to `UserPromptSubmitHookInput`: the images and documents sent with the prompt, with a file path for each image
- Added a `usage_limit` field (`rate_limit_type`, `resets_at`) to `SDKAPIRetryMessage`, sent while unattended retry mode (`CLAUDE_CODE_RETRY_WATCHDOG`) waits for a usage limit to reset
- Fixed `includePartialMessages` sending an interrupted reply's `message_stop` only after the interrupt notice
- Fixed the `anthropic-user-profile-id` custom header having no effect on Amazon Bedrock: the ID now goes in the request body, for models that accept it
- Changed auto mode to check an MCP tool that `toolAliases` puts in place of `Bash` in the same way as it checks `Bash`
- Changed AskUserQuestion answers marked `replied_in_chat` to wait up to 10 seconds for the user's message before Claude responds
- Updated to parity with Claude Code v2.1.348
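
A host could use `usage_limit` to show how long an unattended retry will wait. `resets_at` is the reset time in Unix seconds; `RetryMessage` and `secondsUntilReset` are hypothetical.

```typescript
// Hypothetical subset of SDKAPIRetryMessage.
interface RetryMessage {
  usage_limit?: {
    rate_limit_type?: string;
    resets_at: number; // Unix time in seconds.
  };
}

// Hypothetical helper: whole seconds left, or null when no usage limit was sent.
function secondsUntilReset(message: RetryMessage, nowMs: number): number | null {
  if (!message.usage_limit) return null;
  const remaining = message.usage_limit.resets_at - nowMs / 1000;
  // Clamp at zero in case the reset time has already passed.
  return Math.max(0, Math.ceil(remaining));
}
```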

## 0.3.347

- Added `skippedForFailedBackup` to the `rewindFiles()` result, also on dry runs: how many files it left alone because a backup had failed
- Added `task_id` to the `get_task_output` control response, so that clients sharing a session can tell which task a reply is for
- Added MCP tasks for subagents, on Bedrock, Vertex and Foundry, and with telemetry off, in sessions with `CLAUDE_AUTO_BACKGROUND_TASKS=1` and streaming input
- Fixed `getSessionMessages()` leaving out a session's later turns after a question or permission prompt that was left unanswered
- Fixed plugins in the user's `enabledPlugins` settings missing from pre-started sessions when they weren't installed on the machine
- Fixed `renameSession()` and `tagSession()` on a running session being undone when a large message or tool result followed
- Fixed the message for a 403 from a firewall or proxy starting with "Failed to authenticate"; `error` is still `authentication_failed`
- Fixed `/model` not switching back to the session's first model after `setModel()` had changed it
- Fixed auto mode not seeing a user's message when the app put a note in front of it
- Fixed slash commands that a mod hides with `command.describe` still being listed in the init message and by `supportedCommands()`
- **Breaking:** Changed read-only or `acceptEdits` Bash commands to go to `canUseTool` when they contain `$`, brackets, comments, assignments, newlines or non-ASCII letters; they are denied with `dontAsk` or when there is no callback
- Changed `rewindFiles()` to leave untouched a file whose backup failed and any files created since; both count in `skippedLinks` and are left out of a dry run's `filesChanged`
- Changed a claimed `prewarm()` session to deliver messages from other sessions after its first turn begins, not ahead of its prompt
- Changed the SDK to ignore a final line of Claude Code's output that has no trailing newline; a custom `spawnClaudeCodeProcess` must end every line with a newline
- Changed `credential_expires_at` on result messages to also cover an Enterprise Admin Console sign-in: it gives whichever expires first, that sign-in or the login
- Changed `/code-review`'s findings list: it no longer says Important or uses emoji. Treat a finding as important unless it's labeled Nit, Pre-existing or Ungraded
- Updated the `classifierContext` description: the API's own auto mode check doesn't receive it, so send a person's typed words as a user message
- Removed the `SendFeedbackInput` and `SendFeedbackOutput` types: the `SendFeedback` tool that they described is gone
- Updated to parity with Claude Code v2.1.347
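
The trailing-newline rule matters for a custom `spawnClaudeCodeProcess` that assembles its own output: joining lines with `\n` leaves the last one unterminated. A sketch of the difference, assuming one JSON message per line; `frameLines` and `completeLines` are hypothetical and only model the behavior described above.

```typescript
// Hypothetical writer; one JSON message per line is an assumption.
function frameLines(messages: unknown[]): string {
  return messages.map((message) => JSON.stringify(message) + '\n').join('');
}

// Hypothetical reader: keeps only lines that end with a newline.
function completeLines(output: string): string[] {
  const parts = output.split('\n');
  parts.pop(); // Text after the last newline is either empty or unterminated.
  return parts;
}

const outgoing = [{ type: 'first' }, { type: 'last' }];
const joined = outgoing.map((message) => JSON.stringify(message)).join('\n');

console.log(completeLines(joined).length); // prints 1
console.log(completeLines(frameLines(outgoing)).length); // prints 2
```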

## 0.3.346

- Added `sandbox.allowNewRepositories` to the `Settings` type: on macOS, it lets sandboxed commands clone or create git repositories in the working directory
- Added an optional `part` field (`firstCell`, `totalCells`) to the Read tool's notebook output, set when `cells` holds only some of the notebook
- Added an optional `notText` field to the Read tool's file output, which says why Edit and Write would refuse the file
- Fixed shell commands with a `timeout` over `BASH_MAX_TIMEOUT_MS` being stopped early after they moved to the background
- Fixed skills with `context: fork` reporting only success when their agent hit `maxTurns` or wasn't loaded
- Fixed MCP tools not updating when a server sends `tools/list_changed` without declaring `tools.listChanged`
- Fixed `sessionStore` resume failing on macOS and Linux once the login expired, and on macOS not finding a Keychain login when `CLAUDE_CONFIG_DIR` is set
- Fixed `SpareProcess.claim()` failing as busy when another session had sent a message to the `prewarm()` process
- Changed prompt streams and `Query.streamInput()` to refuse control messages with a `TypeError`, which ends a `query()`; `update_environment_variables` items are skipped with a process warning
- Changed the `sandbox` option: `filesystem.disabled: true` in inline `settings` no longer applies if the option lists any `credentials.files`; set it in the option instead
- Changed the order of `supportedCommands()` and of `slash_commands` in the init message: among Claude Code's own commands, the most used, such as `/compact`, now come first
- Updated to parity with Claude Code v2.1.346
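
The `part` field could be used to tell how much of a notebook a read left out. `NotebookReadOutput` and `cellsOutsidePart` are hypothetical names.

```typescript
// Subset of the Read tool's notebook output.
interface NotebookReadOutput {
  file: {
    cells: unknown[];
    part?: { firstCell: number; totalCells: number };
  };
}

// Hypothetical helper: how many cells were not returned.
function cellsOutsidePart(output: NotebookReadOutput): number {
  if (!output.file.part) return 0; // No part field: cells holds the whole notebook.
  const { totalCells } = output.file.part;
  return Math.max(0, totalCells - output.file.cells.length);
}
```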

## 0.3.345

- Added `settingsDelivery: 'initialize'`, which sends inline `settings` and `sandbox` to Claude Code after it starts instead of on its command line; needs Claude Code 2.1.327 or newer
- Added `@anthropic-ai/claude-agent-sdk/testing` (alpha), which exports `runSessionStoreConformance` for testing a `SessionStore` adapter in any test runner
- Added optional `model` and `context_window` fields to `BaseHookInput`
- Added `permissions.webFetchAllowRulesSkipAsk` and `sandbox.allowManagedExcludedCommandsOnly` to the `Settings` type
- Fixed `setModel()` being ignored for a whole turn when it arrived just as the turn started
- Fixed the browser SDK's event stream dropping background-task progress that the server sends without storing it
- Changed tool calls written after `AskUserQuestion` in the same reply: only read-only tools start before the question is answered, and calls that have not started by then get a skipped result
- Changed the `sandbox` option: an `allowRead` entry in inline `settings` that falls inside the option's `denyRead` no longer applies; list it in the option's `allowRead` instead
- Deprecated leaving `settingsDelivery` unset: a future release defaults to `'initialize'`; apps on an older Claude Code must update or set `'argv'`
- Deprecated passing `assistant` or `compact_boundary` messages to a `query()` prompt stream or `streamInput()`: they now warn, and a later release will refuse them. Use `resume` to continue a chat
- Updated to parity with Claude Code v2.1.345
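
An app that may run against an older Claude Code could set `settingsDelivery` explicitly from the version it finds. A minimal sketch, assuming plain numeric `major.minor.patch` versions; `isAtLeast` and `pickSettingsDelivery` are hypothetical helpers.

```typescript
// Hypothetical comparison; assumes numeric parts with no pre-release suffix.
function isAtLeast(version: string, minimum: string): boolean {
  const actual = version.split('.').map(Number);
  const required = minimum.split('.').map(Number);
  for (let i = 0; i < required.length; i++) {
    const part = actual[i] ?? 0;
    if (part !== required[i]) return part > required[i];
  }
  return true; // All compared parts are equal.
}

// Hypothetical helper: 'initialize' needs Claude Code 2.1.327 or newer.
function pickSettingsDelivery(claudeCodeVersion: string): 'initialize' | 'argv' {
  return isAtLeast(claudeCodeVersion, '2.1.327') ? 'initialize' : 'argv';
}
```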

## 0.3.344

- Updated to parity with Claude Code v2.1.344

## 0.3.343

- Updated to parity with Claude Code v2.1.343

## 0.3.342

- Updated to parity with Claude Code v2.1.342

## 0.3.341

- Added the `customHeadersHelper` setting: a command that prints HTTP headers as JSON, which are added to model requests and to requests to a Claude apps gateway
- Added a warning when the sandbox is turned on but can't start on Linux or WSL: a message in the conversation with `stream-json` output, and a line on stderr otherwise
- Added a line on stderr when a marketplace or plugin from managed settings can't be installed; apps that merge stderr into stdout will see it
- Fixed one invalid definition in the `agents` option silently dropping every agent; valid agents now load, and a warning lists the problems
- Fixed `resumeSessionAt` with `forkSession` failing for a message from before a compaction
- Changed `plugin_errors` in the init message to also list managed plugins that are missing because they or their marketplace weren't installed, so an existing check on this field may now fail
- Updated to parity with Claude Code v2.1.341

## 0.3.340

- Added `lockedEffortLevel` to the `Settings` type: a managed setting for an effort level that users can't change
- Added `CLAUDE_CODE_ENABLE_BG_SHELL_PRESSURE_REAP`: with it set, an idle headless session stops its background commands when memory runs critically low
- Fixed forked sessions telling Claude that background tasks still running in the original session had stopped
- Changed the `acceptEdits` permission mode to no longer cover `mv`: it goes to `canUseTool` unless a rule such as `Bash(mv *)` allows it
- Deprecated the peer dependency `@modelcontextprotocol/sdk` (MCP SDK v1): a 0.3.x release, at least 7 days after this one, replaces it with `@modelcontextprotocol/server` `^2.3.0` (MCP SDK v2)
- Deprecated imports from `@modelcontextprotocol/sdk` in an app that does not declare it: add it to your own dependencies now, because the release with the v2 peer removes it
- Deprecated the MCP SDK v1 server in `createSdkMcpServer().instance`: the release with the v2 peer makes it v2, with a new type. `createSdkMcpServer({ name, tools })` and `tool()` keep their arguments
- Updated to parity with Claude Code v2.1.340
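
To keep `mv` from going to `canUseTool` under `acceptEdits`, an app could add the `Bash(mv *)` rule to its settings. This sketch assumes allow rules live in a `permissions.allow` list; `PartialSettings` and `withAllowRule` are hypothetical.

```typescript
// Hypothetical subset of the settings; permissions.allow is an assumed location.
interface PartialSettings {
  permissions?: { allow?: string[]; deny?: string[] };
}

// Hypothetical helper: returns settings with the rule present exactly once.
function withAllowRule(settings: PartialSettings, rule: string): PartialSettings {
  const allow = settings.permissions?.allow ?? [];
  if (allow.includes(rule)) return settings;
  return {
    ...settings,
    permissions: { ...settings.permissions, allow: [...allow, rule] },
  };
}

const mvSettings = withAllowRule({}, 'Bash(mv *)');
```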

## 0.3.339

- Added the `askWhenAutoModeCannotCheck` option: where auto mode's safety check isn't available, actions go to `canUseTool` instead of being refused. Set it only if a person answers those requests
- Fixed a reply's partly streamed text being lost when the connection broke off and no retry finished it; the text is now kept as an assistant message marked `aborted: true`
- Fixed apps started inside a local Desktop Code session waiting on a background status request after each turn
- Removed the unused `ClaudeDesignInput` and `ClaudeDesignOutput` types from `sdk-tools.d.ts`
- Updated to parity with Claude Code v2.1.339
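
Now that partly streamed text is kept, a host may want to mark it as incomplete. A small sketch in which the host keeps the reply in its own `text` string; `AssistantEntry`, `renderReply` and the label are hypothetical.

```typescript
// Hypothetical host-side record: the reply's text plus the message's aborted flag.
interface AssistantEntry {
  text: string;
  aborted?: boolean;
}

// Hypothetical helper: appends a label when the reply was cut off.
function renderReply(entry: AssistantEntry): string {
  return entry.aborted === true ? `${entry.text} [incomplete]` : entry.text;
}
```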

## 0.3.338

- Updated to parity with Claude Code v2.1.338

## 0.3.337

- Added `reason: "unfinished_at_resume"` and `task_type` to the `task_notification` message that closes a task left unfinished by an earlier process
- Added `api-request-route` entries to transcripts and session stores, naming the API provider a conversation may have used; `forkSession` copies them
- Added `auto_mode_unchecked` to `permission_denials` entries for actions auto mode could not check
- Fixed `--replay-user-messages` never echoing a message whose turn was interrupted by a follow-up before any output
- Changed the error of a failed `rewindFiles()` to hold the reason alone, without "Failed to rewind: " in front
- Changed auto mode to read a message sent with `origin: { kind: 'human' }` together with the question from Claude that it answers; set it only on text that a person typed
- Changed a run with an action that auto mode could not check to end with `is_error: true` and throw; `CLAUDE_CODE_DISABLE_UNCHECKED_ACTIONS_ERROR=1` opts out
- Updated to parity with Claude Code v2.1.337
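
When a run ends with `is_error: true`, a host could look at `permission_denials` to see which actions auto mode could not check. `auto_mode_unchecked` is an optional string (`'no_check_in_session'` or `'no_verdict'`) and each entry has a `tool_name`; `DenialEntry` and `uncheckedTools` are hypothetical.

```typescript
// Subset of a permission_denials entry.
interface DenialEntry {
  tool_name: string;
  auto_mode_unchecked?: 'no_check_in_session' | 'no_verdict';
}

// Hypothetical helper: tool names of the denials that auto mode could not check.
function uncheckedTools(denials: DenialEntry[]): string[] {
  return denials
    .filter((denial) => denial.auto_mode_unchecked !== undefined)
    .map((denial) => denial.tool_name);
}
```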

## 0.3.336

- Added `config` to `PermissionDecisionClassification`, so a host can report a permission answer that it made without asking anyone
- Fixed SDK-hosted Remote Control sessions losing messages and tool results when an upload was rejected: it is now sent again in smaller parts, leaving out oversized content
- Fixed `query()` throwing only an exit code, without the error's text, when a background agent reported back after a failed turn
- Updated to parity with Claude Code v2.1.336

## 0.3.335

- Added the `Interrupt` hook event and `InterruptHookInput` type
- Added `utilization_precise` to the `get_usage` response's rate-limit windows and `model_scoped` rows: the same percentage to one decimal place, when the server sends it
- Changed the Agent tool's `tool_use_result` so `content` no longer opens with the list of tools a subagent called
- Changed Read's PDF page results: read the images from `tool_result`, or in a `PostToolUse` hook that the call waits for, rather than from `file.outputDir` afterwards
- Updated to parity with Claude Code v2.1.335
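
Because the server does not always send `utilization_precise`, display code needs a fallback. A minimal sketch, assuming the coarser percentage is in a field named `utilization`; `RateLimitRow` and `formatUtilization` are hypothetical.

```typescript
// Hypothetical subset of a rate-limit window or model_scoped row.
interface RateLimitRow {
  utilization: number; // Assumed name of the coarser percentage.
  utilization_precise?: number;
}

// Hypothetical helper: one decimal place when the precise value is present.
function formatUtilization(row: RateLimitRow): string {
  return row.utilization_precise !== undefined
    ? `${row.utilization_precise.toFixed(1)}%`
    : `${row.utilization}%`;
}
```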

## 0.3.334

- Added `duration_ms` to `task_notification` for shell commands: how long the command ran
- Added `consumer_terms_review_in_terminal` and `consumer_terms_accept_on_web` to `startup_failure_reason`, for a start that ends because the updated Consumer Terms are awaiting an answer
- Added `old_cell_type` to `NotebookEdit` tool results for `replace` and `delete` operations
- Added `tool_use_result` to a subagent's PushNotification result message, and to its WebFetch result message when the fetch got no page
- Added `resume_target_not_found` to `startup_failure_reason`, for the result Claude Code writes when `--resume` finds no conversation to load
- Fixed `SYSTEM_PROMPT_DYNAMIC_BOUNDARY` being ignored on Bedrock, Agent Platform, Foundry and gateways, or with experimental betas off: the text above it now gets a cache breakpoint. The text sent is unchanged
- Fixed the browser SDK's WebSocket transport leaving a pending write and a connection behind when closed or aborted before it connected
- Fixed a tool call to an in-process MCP server ending early when the server sent a request of its own with the same id
- Changed auto-compact's per-model default to about 400K tokens on most current 1M-context models (rolling out; already on with third-party providers); to keep 1M, set a model's `autoCompactWindow` under `modelSettings`
- Changed `SlashCommand` rows in `commands` lists: a command is now listed under its own name if its display name runs another command (no row if it is hidden) or can't be sent as a slash command
- Updated to parity with Claude Code v2.1.334
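
The new `startup_failure_reason` values could be mapped to hints for the user, with a default branch for values added later. The wording of each hint is inferred from the value's name, and `startupHint` is a hypothetical helper.

```typescript
// Hypothetical helper; the hint text is an assumption based on each value's name.
function startupHint(reason: string): string {
  switch (reason) {
    case 'consumer_terms_review_in_terminal':
      return 'Review the updated Consumer Terms in a terminal.';
    case 'consumer_terms_accept_on_web':
      return 'Accept the updated Consumer Terms on the web.';
    case 'resume_target_not_found':
      return 'No conversation was found to resume.';
    default:
      // Unknown values still produce a readable message.
      return `Startup failed: ${reason}`;
  }
}
```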

## 0.3.333

- **Breaking:** Changed the `mcpServersDelivery` default to `'initialize'`: apps that pass stdio, HTTP or SSE `mcpServers` to their own Claude Code older than 2.1.326 must update Claude Code or set `'argv'`
- Added `description` to `tool_progress` heartbeat messages of Bash, PowerShell, Agent and Monitor calls, so a host that connects mid-call can say what is running
- Added optional `gitOperation.pr.changed` to Bash and PowerShell results: `false` when `gh` reported that it had nothing to do
- Fixed `getSubagentMessages()` dropping tool calls and results when a subagent ran several tools in parallel
- Fixed `getSessionMessages()` hanging forever on transcripts over 2 GiB, and `getSubagentMessages()` and `forkSession()` doing the same on Bun
- Fixed hosts not being told when some permission rules in their answer could not be saved to their settings file
- Updated to parity with Claude Code v2.1.333
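
Since `gitOperation.pr.changed` is optional, a falsy check would confuse a missing field with a reported no-op. A small sketch of the stricter comparison; `ShellResult` and `prWasNoOp` are hypothetical, and each level is assumed to be optional.

```typescript
// Hypothetical subset of a Bash or PowerShell result; optional levels are assumed.
interface ShellResult {
  gitOperation?: { pr?: { changed?: boolean } };
}

// Hypothetical helper: true only when changed is explicitly false.
function prWasNoOp(result: ShellResult): boolean {
  return result.gitOperation?.pr?.changed === false;
}
```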

## 0.3.332

- Added `tool_result_meta[].rewritten_by_plugin`, set when a mod's `session.append` hook changed a tool result
- Added the `PreSkillShellCommand` hook event with its input and output types
- Fixed auto mode, from Opus 4.8 on, missing mid-turn user messages where feature flags aren't fetched, such as on cloud providers or with telemetry off. These messages count as the user's: mark other text `isSynthetic: true`
- Changed `Query.setPermissionMode()` to resolve with `{ mode }`, the mode now in effect, or `undefined`; code that holds its promise as `Promise<void>` no longer compiles
- Updated to parity with Claude Code v2.1.332
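
Code updated for the new `setPermissionMode()` result has to handle `undefined` as well as `{ mode }`. A minimal sketch, with modes simplified to strings; `ModeSwitcher`, `reportedMode` and `switchMode` are hypothetical, and treating `undefined` as "not reported" is an assumption.

```typescript
type ModeResult = { mode: string } | undefined;

// Hypothetical stand-in for the one Query method used here.
interface ModeSwitcher {
  setPermissionMode(mode: string): Promise<ModeResult>;
}

// Assumption: undefined means no mode was reported, so this returns null.
function reportedMode(result: ModeResult): string | null {
  return result?.mode ?? null;
}

// Hypothetical wrapper: returns the reported mode rather than the requested one.
async function switchMode(query: ModeSwitcher, mode: string): Promise<string | null> {
  return reportedMode(await query.setPermissionMode(mode));
}
```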

## 0.3.331

- Added `sideload_flags_disabled` to `startup_failure_reason`, for a start that the managed `disableSideloadFlags` setting refuses because of a flag or launch option
- Added `processing_at` to `getCcrEvent()`, and fixed browser SDK `sse` queries dropping the server's queued notices
- Fixed the browser SDK ignoring `Retry-After` when a session's event stream is refused
- Fixed the Edit and Write tool results not reporting that `canUseTool` changed the text through `updatedInput`
- Fixed `listSessions()` without a limit opening every transcript at once, which could leave sessions out when the open-file limit was reached
- Changed `rewindFiles()` to refuse under a managed `fileCheckpointingEnabled: false`, and fixed it deleting files after a restore had failed
- Changed `task_notification.output_file` to name a foreground subagent's output file, as it already does for background subagents
- Updated to parity with Claude Code v2.1.331

## 0.3.330

- Added a `system/informational` warning, tagged `settings_not_in_effect`, when `settings` or a user, project or local settings file fails validation and is not in effect
- Fixed Claude still waiting for a background agent that `stopTask()` stopped just as it finished
- Fixed variables that a `SessionStart` hook writes to `CLAUDE_ENV_FILE` not reaching the Bash tool with the `continue` option
- Fixed Google Cloud's Agent Platform sessions ignoring `fastMode` in `settings` when the model comes from `ANTHROPIC_MODEL` or a settings file; such sessions now bill at the fast mode price
- Fixed the initialize response's `fast_mode_state` describing the default model instead of the model the session runs
- Fixed a lost or swapped tool result from an SDK MCP server when a call overlapped a reconnect; while an earlier request is unanswered, a new one can carry an `id` of 1,048,576 or more
- Changed the TypeScript SDK's `query()` to fail with an error when `settings` is a JSON string that doesn't parse
- Updated to parity with Claude Code v2.1.330
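
An app that takes a `settings` JSON string from a user could check it before calling `query()` and show the parse error itself. This sketch checks JSON syntax only, not whether the settings are valid; `settingsParseError` is a hypothetical helper.

```typescript
// Hypothetical helper: null when the string parses, otherwise the parser's message.
function settingsParseError(json: string): string | null {
  try {
    JSON.parse(json);
    return null;
  } catch (err) {
    return err instanceof Error ? err.message : String(err);
  }
}
```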

## 0.3.329

- Added a `system/informational` warning, tagged `managed_hooks_not_loaded`, when hooks in managed settings fail to load
- Added `permissions.workingDirectoriesExclude` to the `Settings` type: paths, read only from `--settings` and settings the host sends, that the working-directory read and write blocks treat as outside
- Fixed sessions bound with `SpareProcess.claim()` ignoring `autoCompactWindow` from the folder's settings or the claim's `settings`
- Fixed retained memory when an in-process MCP server does not answer its start-up handshake
- Fixed memory growth in long sessions that use `--replay-user-messages`: the SDK no longer keeps echoes of its own tool results and permission answers
- Fixed an MCP server that a plugin started at launch staying connected after the plugin was disabled or uninstalled and `reload_plugins` ran, in headless and SDK sessions
- Fixed `rewind_conversation` removing history under a message sent right after a model change: the request is now refused with "commands queued", and callers can send it again
- Improved memory use of idle SDK sessions: after 30 seconds idle, large tool result data that no model request reads is released, except while Remote Control is on
- Changed the error when the macOS Keychain can't save a refreshed login: `error` is now `invalid_request`, not `authentication_failed`, and `api_error_status` is `null`, not 401
- Updated to parity with Claude Code v2.1.329
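
After the Keychain change, a host check for a rejected login no longer matches a failed Keychain save. The sketch below shows such a check; `FailureFields` and `looksLikeRejectedLogin` are hypothetical, and the host collects `error` from the assistant message and `api_error_status` from the result message.

```typescript
// Hypothetical host-side shape: error from the assistant message, api_error_status from the result message.
interface FailureFields {
  error: string;
  api_error_status: number | null;
}

// Hypothetical check: matches only authentication_failed together with a 401.
function looksLikeRejectedLogin(failure: FailureFields): boolean {
  return failure.error === 'authentication_failed' && failure.api_error_status === 401;
}

// The values now reported when the Keychain can't save a refreshed login.
const keychainFailure: FailureFields = { error: 'invalid_request', api_error_status: null };
console.log(looksLikeRejectedLogin(keychainFailure)); // prints false
```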

## 0.3.328

- Added `onFailure` to `mcp_tool` hooks in the `Settings` type: with `"block"`, a hook whose call fails blocks the action it guards
- Added `CLAUDE_CODE_DISABLE_DEFERRED_TOOL_RESUME`: set it in the `env` option to stop `resume` and `continue` from running a tool call that a hook deferred; settings can't set it
- Added support for the policy plugin's `allowManagedModsOnly` option in host-supplied `managedSettings`; an admin's managed settings still win
- Fixed the `agent` option: an inline definition in `agents` now wins over a user, project, plugin or built-in agent of the same name for model, prompt and hooks
- Fixed the `agent` option: an agent from an agents directory now keeps its system prompt when `systemPrompt` is not set
- Fixed the model saying background agents were still running after an SDK interrupt had stopped them
- Changed subagents to wait for their own subagents by default when `CLAUDE_CODE_FORK_SUBAGENT=0` is set
- Changed a shell command rewritten by a `PermissionRequest` hook: the rewrite's own permission check now decides the sandbox, so a sandbox-excluded rewrite runs outside it; `canUseTool` is unchanged
- Changed `resolveSettings()` on Windows to re-read registry policy every 6 hours while none is set (was 30 minutes)
- Updated to parity with Claude Code v2.1.328
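
Because settings can't set `CLAUDE_CODE_DISABLE_DEFERRED_TOOL_RESUME`, it has to go in the `env` option. A minimal sketch of building that object; the value `'1'` is an assumption, and `withoutDeferredResume` is a hypothetical helper.

```typescript
type EnvVars = Record<string, string | undefined>;

// Hypothetical helper: copies the base environment and adds the variable.
function withoutDeferredResume(base: EnvVars): EnvVars {
  return {
    ...base,
    CLAUDE_CODE_DISABLE_DEFERRED_TOOL_RESUME: '1', // Assumed value.
  };
}

// The PATH value is a placeholder for whatever environment the app passes on.
const sessionEnv = withoutDeferredResume({ PATH: '/usr/bin' });
```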

## 0.3.327

- **Breaking:** Changed `query()`, `startup()` and `prewarm()` to refuse options that can't be sent to Claude Code, such as an agent with a circular or BigInt field. Fix the named option
- **Breaking:** Changed hook options to require arrays: a hook event's value and a matcher's `hooks`. A Set, generator, plain object, `true` or number is now refused
- Fixed `task_started` sending Claude Code's own text, such as a task notification, as `prompt` when a background subagent is woken; such an event now has no `prompt`
- Fixed Claude reporting a background agent as still running when its permission request had waited on `canUseTool` for 30 seconds or more
- Reverted 0.3.326's fix for a tool result from an SDK MCP server being lost, or delivered to another call, after a reconnect
- Changed the JSON-RPC `id` of requests to an SDK MCP server back from a string to a number
- Changed background retries for most MCP servers on other machines, reached by hostname over HTTPS, to continue for about a day after a drop, up from at most about 27 minutes
- Deprecated `createSdkMcpServer()` servers in an agent's `mcpServers`: they are ignored with a warning, and the other options still apply. Move them to top-level `mcpServers`, which gives the main session their tools
- Updated to parity with Claude Code v2.1.327
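
An app that collects hook callbacks in a Set or generator can convert them with `Array.from` before building its options. A sketch with simplified types; `HookFn`, `MatcherEntry` and `toMatcherEntry` are hypothetical, and the `matcher` string field is an assumption.

```typescript
// Hypothetical, simplified callback type; real hook callbacks take arguments.
type HookFn = () => Promise<unknown>;

// Hypothetical matcher shape; the matcher field is an assumption.
interface MatcherEntry {
  matcher: string;
  hooks: HookFn[];
}

// Hypothetical helper: turns any iterable of callbacks into a plain array.
function toMatcherEntry(matcher: string, hooks: Iterable<HookFn>): MatcherEntry {
  return { matcher, hooks: Array.from(hooks) };
}

const registeredHooks = new Set<HookFn>([async () => ({})]);

// Both the event's value and the matcher's hooks are arrays.
const hookOptions = { PreToolUse: [toMatcherEntry('Bash', registeredHooks)] };
```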

## 0.3.326

- Added `mcpServersDelivery: 'initialize'`: sends `mcpServers` in the initialize request instead of on Claude Code's command line; needs the bundled Claude Code or newer
- Added `getSessionInfo()` to the `/core` entry
- Added `message_uuid` to `cancel_async_message` responses, naming the dropped message
- Added a warning on stderr and as a `system/informational` message when a tool list has an entry that doesn't look like a complete rule
- Added a `system/informational` warning, tagged `managed_mcp_arrived`, when an administrator's `managed-mcp.json` arrives during a session and your own MCP servers stop loading
- Fixed a tool call in a running turn reconnecting to an MCP server just removed with `setMcpServers()`, or reporting that it needs authentication; the call is now refused
- Fixed `resumeSessionAt` failing on an empty reply, and a resumed session losing recent turns after a crash when the previous turn ended with one
- Fixed a tool result from an SDK MCP server being lost, or delivered to another call, when a long call overlapped a reconnect of the SDK MCP servers
- Fixed a hook request that arrives while the SDK is still starting up being refused instead of answered
- Improved how secrets are masked in the `description` passed to `canUseTool`; `input` itself is unchanged
- Improved the first turn after `SpareProcess.claim()`: it no longer waits up to 500 ms for the stdio MCP servers the claim starts, where tool search loads their tools on demand
- Changed the JSON-RPC `id` of requests to an SDK MCP server from a number to a string
- Changed `rewindFiles()` on macOS, Linux and WSL to leave some files untouched when the sandbox is on, and report them as skipped
- Changed the `register_repo_root` control request to refuse some folders it used to accept
- Deprecated sending `mcpServers` on Claude Code's command line (today's default, `'argv'`): a future release defaults to `'initialize'`; apps running an older Claude Code must update it or set `'argv'`
- Updated to parity with Claude Code v2.1.326
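
JSON-RPC 2.0 allows a request `id` to be a string or a number and requires the response to carry the same value, so code that handles raw messages can avoid depending on either type by echoing the `id` unchanged. A minimal sketch; `RpcRequest` and `makeRpcResponse` are hypothetical names.

```typescript
type RpcId = string | number;

// Hypothetical subset of a JSON-RPC 2.0 request.
interface RpcRequest {
  jsonrpc: '2.0';
  id: RpcId;
  method: string;
}

// Hypothetical helper: copies the id as is, without converting its type.
function makeRpcResponse(request: RpcRequest, result: unknown) {
  return { jsonrpc: '2.0' as const, id: request.id, result };
}
```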

## 0.3.325

- Added `archiveSession()` and `unarchiveSession()`, and an `archived` field on the sessions that `listSessions()` and `getSessionInfo()` return
- Added `refuseIfBusy` to `Query.reloadPlugins()` so a host can have a reload refused while the session is busy
- Added `managed_lock` to `plugin_errors` entries on `system/init`, naming the managed `enabledPlugins` entry that dropped a plugin copy
- Added a `system/informational` warning, tagged `hook_no_verdict`, sent when a `PreToolUse` hook can't run, can't answer or times out and its tool call is not refused
- Added `invalid_config_file` to the `config_file_invalid` startup failure result, with fields for the broken config file's path and its backup's path
- Fixed deny rules (`disallowedTools`, `permissions.deny`, `always_deny`) leaving an in-process SDK MCP tool in Claude's tool list and `system/init` when they name the tool or its server, or match it with a glob
- Fixed `supportedEffortLevels` in model info listing effort levels above the organization's effort cap or the `maxEffortLevel` setting
- Changed the `sandbox` option: sandboxed Bash commands are no longer auto-approved unless `autoAllowBashIfSandboxed: true` is set
- Changed read-only git commands to go through the permission flow instead of being auto-approved when the repository is not trusted and does not belong to the working directory or an additional directory
- Changed `applyFlagSettings()` to reject when a value would make Claude Code discard its settings layer, applying nothing and keeping settings from earlier calls
- Changed `suggestions` on `canUseTool` for Bash and Monitor: a list that holds only rules is sent only when saving those rules would allow the command
- Changed the `ProposeSkillsInput` type: a proposal can carry `edits`, and `skillMd` is optional
- Updated to parity with Claude Code v2.1.325
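
Apps that relied on sandboxed Bash commands being auto-approved now have to opt in. A minimal sketch of that migration; only `autoAllowBashIfSandboxed` comes from the entry above, while the `enabled` field and both helpers are assumptions.

```typescript
// Assumed subset of the `sandbox` option.
interface SandboxOption {
  enabled?: boolean; // assumption: not described in this entry
  autoAllowBashIfSandboxed?: boolean;
}

// Since 0.3.325, only an explicit `true` auto-approves sandboxed Bash commands.
function autoApprovesBash(sandbox: SandboxOption): boolean {
  return sandbox.autoAllowBashIfSandboxed === true;
}

// Hypothetical helper: restore the old behavior, but respect an explicit `false`.
function keepAutoApproval(sandbox: SandboxOption): SandboxOption {
  return {
    ...sandbox,
    autoAllowBashIfSandboxed: sandbox.autoAllowBashIfSandboxed ?? true,
  };
}
```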

## 0.3.324

- Updated to parity with Claude Code v2.1.324

## 0.3.323

- Added `machinePolicy.didNotLoad` (alpha) to the `resolveSettings()` result, which tells a host when a machine policy source may exist but did not load
- Added `matchDeniedModels()` (alpha), which tells a host which models a `deniedModels` list blocks, by Claude Code's own entry rules
- Added the periodic `tool_progress` heartbeat while a turn waits on long-running hooks: `tool_name` is the hook event, `tool_use_id` begins with `hook-`, and `parent_tool_use_id` may name no tool call
- Added `CLAUDE_CODE_DISABLE_AGENT_PROGRESS_SUMMARIES`: set to `1` to turn off subagent progress summaries even when `agentProgressSummaries` is `true` (available since 0.3.318)
- Added `tool_use_result` to a subagent's WebSearch result message when the search did not run or found nothing
- Fixed progress notifications from SDK MCP servers being dropped for tool calls that were still running when the set of SDK MCP servers changed
- Fixed `resolveSettings()` keeping its first reading of a macOS MDM profile or Windows registry policy for the life of the process: it now re-reads after 30 minutes, and sooner after a failed read
- Fixed `forkSession()` with `upToMessageId`: forking at a compaction summary no longer brings back the messages kept after it, and forking at a compaction boundary keeps the conversation before it
- Fixed `getSessionMessages` leaving out a queued prompt that directly follows a compaction summary
- Fixed `canUseTool` suggestions including a Bash allow rule for commands that write to sensitive paths such as `.git` or `.claude`, even though the rule did not prevent the next permission request
- Fixed most `initialize` options, such as agents and skills, being ignored when a `SessionStart` hook supplied the first message
- Fixed an MCP server removed and re-added with `setMcpServers()` staying `needs-auth` with no tools when a tool call had tried to reach it in between
- Fixed `init.plugin_errors` omitting a plugin that is enabled only by project settings and isn't installed; the plugin is now reported as not installed, with the install command
- Changed `init.plugin_errors` to also list load errors of plugins that managed settings enable; a check on this list can trip before the background install ends (`CLAUDE_CODE_SYNC_PLUGIN_INSTALL=1` waits for the install)
- Changed `supersedes` on assistant messages to also be sent after a response whose tool call could not be parsed
- Changed what happens when a tool's permission check fails with an error after a `PreToolUse` hook allowed the call: it now goes to `canUseTool`, or is refused when there is no callback
- Updated to parity with Claude Code v2.1.323
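
A host that pairs every `tool_progress` message with a tool call needs to treat hook heartbeats separately. A minimal sketch using the `hook-` prefix described above; the message shape is a simplified assumption and the helper names are hypothetical.

```typescript
// Assumed subset of a `tool_progress` message.
interface ToolProgress {
  type: "tool_progress";
  tool_name: string;
  tool_use_id: string;
  parent_tool_use_id: string | null;
}

// Hook heartbeats are recognized by the `hook-` prefix on `tool_use_id`.
function isHookHeartbeat(message: ToolProgress): boolean {
  return message.tool_use_id.startsWith("hook-");
}

// For a heartbeat, `tool_name` holds the hook event rather than a tool name.
function progressLabel(message: ToolProgress): string {
  return isHookHeartbeat(message)
    ? `Waiting on ${message.tool_name} hook`
    : `Running ${message.tool_name}`;
}
```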

## 0.3.322

- Updated to parity with Claude Code v2.1.322

## 0.3.321

- Fixed `canUseTool` getting the app's own `PreToolUse` hook reason in `decisionReason` when another hook also asked
- Fixed a `PreToolUse` hook's `ask` being lost when another hook's `defer` finished first and could not be honored
- Fixed every hook being dropped when one event in the `hooks` option is set to `undefined`
- Fixed `WarmQuery.query()` with a string prompt hanging after `startup()` with `resume` when the resumed session finished a turn of its own before the prompt was sent
- Fixed `setMcpServers` closing a folder's `.mcp.json` or local-scope MCP server when passed an in-process server of the same name, in sessions bound with `SpareProcess.claim()`
- Fixed `reloadSkills()`, `reloadPlugins()` and `system/init` dropping project skills, commands or agents after Claude entered a worktree that lacks them
- Fixed sessions hanging on save, and `importSessionToStore()` never rejecting, when memory ran out while a transcript was being read
- Improved `resume` and `continue` on the bundled Claude Code binary: `initialize` is read during boot, so start-up work is less likely to run before your hooks are registered
- Changed queued subagent reports in auto mode to share one model call: each keeps its own message and result, and all but the last end in an empty `result` with `num_turns: 0`
- Changed an SDK MCP server named `claude-in-chrome` to follow the organization's Claude in Chrome policy: where the policy denies it, the server is not connected
- Updated to parity with Claude Code v2.1.321
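
Because queued subagent reports in auto mode now share one model call, a host may see several results with no text. A minimal sketch that skips them before display; the result shape is simplified and the helper names are hypothetical.

```typescript
// Subset of a success result message.
interface TurnResult {
  result: string;
  num_turns: number;
}

// All but the last report in a shared call end with empty text and zero turns.
function isPlaceholderResult(message: TurnResult): boolean {
  return message.result === "" && message.num_turns === 0;
}

// Keep only the results that are not placeholders.
function displayableResults(messages: TurnResult[]): TurnResult[] {
  return messages.filter((message) => !isPlaceholderResult(message));
}
```

Checking both fields keeps an empty reply from a turn that did run (`num_turns` above 0).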

## 0.3.320

- Updated to parity with Claude Code v2.1.320

## 0.3.319

- Added MCP task support in SDK sessions (not on Bedrock, Vertex or Foundry): with `CLAUDE_AUTO_BACKGROUND_TASKS=1` and streaming input, an MCP task runs in the background with `task_type` `"mcp_task"`
- Fixed the OpenTelemetry `claude_code.session.count` metric counting `prewarm()` processes that were never claimed; a pre-started process now counts once, when `SpareProcess.claim()` succeeds
- Fixed `session_writes_lost` listing the wrong session in `transcript_session_ids` after `/clear` in a session resumed from a transcript file outside the projects folder
- Improved `deleteSession()` to reject with `ENOTEMPTY` if the session's folder could not be fully deleted
- Changed `session_writes_lost` to be sent only when the CLI exits 0; a run that ends on an error result now gets only the stderr line
- Updated to parity with Claude Code v2.1.319

## 0.3.318

- Added an optional `credential_expires_at` field to result messages: when the stored claude.ai sign-in in use expires
- Added the `config_file_invalid` startup failure reason, reported when a configuration file read at startup isn't valid JSON
- Fixed the interrupt response missing a message held behind a model change: like a queued message, it is now listed, cancelled with `cancel_queued`, and stopped at start-up
- Changed `agentProgressSummaries`: while the subagent waits for a response on a likely-cold prompt cache, a summary can wait up to 5 minutes, and is not sent if the subagent ends first
- Changed `status` in `PushNotificationInput` to optional
- Updated to parity with Claude Code v2.1.318

## 0.3.317

- Added `onFailure` to hook matchers: with `"block"`, a hook that throws or returns invalid output blocks the action
- Added a warning message in the stream when a hook callback fails
- Added a `session_writes_lost` system message, sent after the last result when a full disk or disk quota kept the CLI from saving the session transcript or `~/.claude.json`
- Added `initialize_not_first` to `startup_failure_reason`, for a `--await-initialize` launch whose first stdin line is not the `initialize` request
- Added `task.description` to the TaskCreate tool's `tool_use_result`: the description the task was created with
- Added `lossy` to `readFile()` UTF-8 responses: `true` when decoding replaced bytes that are not valid UTF-8
- Removed the `file_unchanged` variant of `FileReadOutput` in `sdk-tools.d.ts`; a repeated Read now returns the file content
- Fixed `setMcpServers` closing a folder's `.mcp.json` and local-scope MCP servers in sessions started with `prewarm()` and bound with `SpareProcess.claim()`
- Updated to parity with Claude Code v2.1.317
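
The meaning of the `lossy` flag can be reproduced with the standard `TextDecoder`. This is a sketch of the concept, not the SDK's implementation, and `decodeUtf8` is a hypothetical helper.

```typescript
// Hypothetical helper: decode UTF-8 and report whether any bytes were replaced.
function decodeUtf8(bytes: Uint8Array): { text: string; lossy: boolean } {
  try {
    // `fatal: true` makes decode() throw on an invalid byte sequence.
    const text = new TextDecoder("utf-8", { fatal: true }).decode(bytes);
    return { text, lossy: false };
  } catch {
    // The default mode substitutes U+FFFD for each invalid sequence.
    return { text: new TextDecoder("utf-8").decode(bytes), lossy: true };
  }
}
```

Searching the decoded text for U+FFFD is not a substitute for the flag, because a valid file can contain that character. Writing lossy text back to disk would change the original bytes.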

## 0.3.316

- Added `permissions.blockReadsExemptPaths` to the `Settings` type: paths that `blockReadsOutsideWorkingDirectories` lets through without making them working directories; the list is read only from `--settings` and from settings the host sends
- Updated to parity with Claude Code v2.1.316

## 0.3.315

- Updated to parity with Claude Code v2.1.315

## 0.3.314

- Added `sandbox_required_unavailable` to `startup_failure_reason`, for the result Claude Code writes when a required sandbox cannot run
- Added `permissions.blockWritesOutsideWorkingDirectories` to the `Settings` type
- Added `prewarm()` (alpha) to the `@anthropic-ai/claude-agent-sdk/core` entry point
- Fixed a settings file left out of `settingSources` still supplying some settings, such as auto mode rules and saved permission consents
- Updated to parity with Claude Code v2.1.314
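
New `startup_failure_reason` values arrive over several releases, so a host may want a lookup with a fallback for values it does not know yet. A minimal sketch: the reason strings come from this changelog, while the hint text and helper name are hypothetical.

```typescript
// Reason strings are from this changelog; the hint wording is illustrative.
const STARTUP_HINTS = new Map<string, string>([
  ["sandbox_required_unavailable", "A required sandbox cannot run."],
  ["config_file_invalid", "A configuration file is not valid JSON."],
  ["initialize_not_first", "The first stdin line was not the initialize request."],
  ["provider_not_allowed", "The provider is not allowed by settings."],
]);

// Hypothetical helper: return undefined when there was no known startup failure.
function startupHint(result: { startup_failure_reason?: string }): string | undefined {
  const reason = result.startup_failure_reason;
  if (reason === undefined) return undefined;
  // Fall back to the raw value so newer reasons are still shown.
  return STARTUP_HINTS.get(reason) ?? `Startup failed: ${reason}`;
}
```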

## 0.3.313

- Updated to parity with Claude Code v2.1.313

## 0.3.312

- Added `autoMode`, `skipAutoPermissionPrompt`, `useAutoModeDuringPlan` and `permissions.disableAutoMode` to the `Settings` type
- Added `unanswered` (`skipped`, `replied_in_chat` or `dismissed`) to AskUserQuestion answers' per-question `annotations`; send it only when `system/init` lists the `ask_user_question_unanswered_v1` capability
- Fixed `resolveSettings()` returning mistyped managed auto-mode settings, such as `permissions.disableAutoMode: true`, as written instead of reading them as the CLI does; a user or project settings file whose auto-mode keys hold an invalid value is now skipped, as in the CLI
- Updated to parity with Claude Code v2.1.312
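
The `unanswered` annotation is gated on a capability. A minimal sketch of that check, assuming the host has the `system/init` capabilities as a list of strings; the type and helper names are hypothetical.

```typescript
type UnansweredReason = "skipped" | "replied_in_chat" | "dismissed";

// Assumed subset of a per-question annotation.
interface QuestionAnnotation {
  unanswered?: UnansweredReason;
}

// Include `unanswered` only when the CLI advertised support for it.
function annotateUnanswered(
  capabilities: string[],
  reason: UnansweredReason,
): QuestionAnnotation {
  return capabilities.includes("ask_user_question_unanswered_v1")
    ? { unanswered: reason }
    : {};
}
```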

## 0.3.311

- Added `cacheCreationEphemeral5mInputTokens` and `cacheCreationEphemeral1hInputTokens` to `ModelUsage`, splitting `cacheCreationInputTokens` by cache lifetime
- Changed background start-up work to wait until the first model request is sent, for about 10 seconds at most, when the first message arrives during start-up
- Changed the minimum supported Node.js version from 18.0.0 to 18.14.0
- Updated to parity with Claude Code v2.1.311
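
The split by cache lifetime lets a host weight the two kinds of cache writes differently. A minimal sketch, treating a missing field as zero since both are optional and taking per-million-token prices as caller-supplied inputs; the helper name is hypothetical.

```typescript
// Subset of `ModelUsage`.
interface CacheWriteUsage {
  cacheCreationEphemeral5mInputTokens?: number;
  cacheCreationEphemeral1hInputTokens?: number;
}

// Hypothetical helper: prices are per million tokens and come from the caller.
function cacheWriteCost(
  usage: CacheWriteUsage,
  pricePerMillion5m: number,
  pricePerMillion1h: number,
): number {
  const weighted =
    (usage.cacheCreationEphemeral5mInputTokens ?? 0) * pricePerMillion5m +
    (usage.cacheCreationEphemeral1hInputTokens ?? 0) * pricePerMillion1h;
  return weighted / 1_000_000;
}
```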

## 0.3.310

- Updated to parity with Claude Code v2.1.310

## 0.3.309

- Fixed host-supplied `managedSettings` dropping `disableAllHooks`, `disableSkillShellExecution` and empty `allowedHttpHookUrls` / `httpHookAllowedEnvVars` lists
- Changed `extractFromBunfs()` to extract the embedded CLI into its own per-user temp directory (`claude-agent-sdk-<uid>`, or `claude-agent-sdk` on Windows) instead of Claude Code's temp root
- Changed `extractFromBunfs()` to reuse an already-extracted file only when its bytes match the embedded binary, replacing it otherwise
- Updated to parity with Claude Code v2.1.309
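
The two `extractFromBunfs()` rules can be sketched as pure functions. The directory names come from the entries above; the helper names and the byte-by-byte comparison are assumptions, not the SDK's code.

```typescript
// Per-user directory name; Windows uses the name without a uid suffix.
function extractDirName(isWindows: boolean, uid: number): string {
  return isWindows ? "claude-agent-sdk" : `claude-agent-sdk-${uid}`;
}

// Reuse an existing file only when it matches the embedded binary exactly.
function canReuse(existing: Uint8Array | undefined, embedded: Uint8Array): boolean {
  if (existing === undefined || existing.length !== embedded.length) return false;
  return existing.every((byte, index) => byte === embedded[index]);
}
```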

## 0.3.308

- Updated to parity with Claude Code v2.1.308

## 0.3.307

- Added `wakeup_source` to the `command_lifecycle` `started` frame of a scheduled wakeup or task, and `scheduled_for` for a wakeup (capability `lifecycle_wakeup_source_v1`), so a host can tell which one fired
- Added `supportedDialogKinds` to browser SDK `query()`, sent on `initialize`; a non-empty list requires `onUserDialog`
- Updated to parity with Claude Code v2.1.307

## 0.3.306

- Updated to parity with Claude Code v2.1.306

## 0.3.305

- Added `recommendations` and `fix` to the `get_usage` response's behavior windows
- Fixed servers set with `setMcpServers` being replaced later in the session by a same-named server from the user's own settings
- Fixed `startup()` with `initializeTimeoutMs: null` counting time spent in SessionStart or Setup hooks against its 60-second limit; `null` now works like leaving the option out
- Changed the `startup()` and `prewarm()` timeout error for a start with no open SessionStart or Setup hook: it lists possible causes and no longer says to check authentication and network
- Updated to parity with Claude Code v2.1.305

## 0.3.304

- Added `suspendSseStream(query)` and `resumeSseStream(query)` to the browser SDK: close a query's event stream and reopen it later without ending the query
- Added stable row ids to `getContextUsage()`, and, when the CLI answers on its own stdio, plugin ids, agent and skill file paths, and per-server MCP instruction token shares
- Fixed `startup()` without `initializeTimeoutMs` timing out while a SessionStart or Setup command hook was running: up to 10 minutes of that time no longer counts toward the 60-second limit, and the timeout error now says what the process reported
- Fixed `startup()` keeping every `hook_progress` message of a running SessionStart or Setup hook in memory until it resolved; it now keeps only the newest one for each hook
- Updated to parity with Claude Code v2.1.304
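
The `startup()` timeout rule, when no `initializeTimeoutMs` is passed, amounts to subtracting a capped amount of hook time before comparing against the limit. A minimal sketch of that arithmetic; the limits come from the entry above, and the helper names are hypothetical.

```typescript
const LIMIT_MS = 60_000; // 60-second startup limit
const MAX_EXCLUDED_HOOK_MS = 10 * 60_000; // at most 10 minutes of hook time is excluded

// Time that counts toward the limit once hook time is discounted.
function countedMs(elapsedMs: number, hookMs: number): number {
  return elapsedMs - Math.min(hookMs, MAX_EXCLUDED_HOOK_MS);
}

function timedOut(elapsedMs: number, hookMs: number): boolean {
  return countedMs(elapsedMs, hookMs) > LIMIT_MS;
}
```

Under this reading, a 5-minute start with 4.5 minutes in hooks counts as 30 seconds and passes, while a 12-minute start with 11.5 minutes in hooks counts as 2 minutes and times out.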

## 0.3.303

- Updated to parity with Claude Code v2.1.303

## 0.3.302

- Fixed structured output results delivering a response's output as `structured_output` when the API refused that response; the result is now an error with no payload
- Changed an omitted `permissionMode` to start in `default` mode on third-party providers, with telemetry off or on a fresh install; pass `permissionMode: 'auto'` to keep auto mode
- Changed fork subagents (`subagent_type: "fork"`) to be on by default in SDK sessions, as in the terminal; `run_in_background` is still offered, and `CLAUDE_CODE_FORK_SUBAGENT=0` turns them off
- Updated to parity with Claude Code v2.1.302
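
The mode chosen for an omitted `permissionMode` differs between 0.3.286 and 0.3.302, so an app that needs one behavior can set the option explicitly. A minimal sketch with a simplified options type; the `cwd` field and the helper name are assumptions.

```typescript
// Assumed subset of the query options.
interface QueryOptions {
  cwd?: string; // assumption: stands in for any other option
  permissionMode?: string;
}

// Hypothetical helper: fill in a mode only when the caller left it out.
function pinPermissionMode(options: QueryOptions, mode: "default" | "auto"): QueryOptions {
  return { ...options, permissionMode: options.permissionMode ?? mode };
}
```

The trade-off is that the option is no longer omitted, so the choice is not left to a settings `defaultMode`.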

## 0.3.301

- Added per-tool permission policies to `sdk`-type MCP server configs: `tools` entries with `permission_policy` set to `always_ask` or `always_deny`, applied on `initialize` and `setMcpServers()`
- Added `BUILTIN_TOOL_NAMES` and `LEGACY_TOOL_NAME_ALIASES` exports: the public built-in tool names and their earlier names, for checking permission rules and tool settings
- Added `addPlugins` to `Query.reloadPlugins()` so a host can load more plugin folders into a running session
- Fixed `setModel()` with a model ID failing while the account is at its five-hour or weekly usage limit; the model now applies and the next message reports the limit
- Changed the error when a full disk keeps the login from being refreshed: `error` is now `invalid_request`, not `authentication_failed`, and `api_error_status` is `null`, not 401
- Changed `mcpServerStatus()` to still report a tool's `_meta.ui.visibility` when the rest of its `_meta.ui` fails validation
- Updated to parity with Claude Code v2.1.301
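
A per-tool policy list might look like the following sketch. `permission_policy` and its two values come from the entry above; the `name` key, the tool names and the lookup helper are assumptions, so check the SDK's types for the exact shape.

```typescript
type PermissionPolicy = "always_ask" | "always_deny";

// Assumption: each `tools` entry identifies its tool with a `name` key.
interface ToolPolicyEntry {
  name: string;
  permission_policy: PermissionPolicy;
}

// Hypothetical tool names.
const toolPolicies: ToolPolicyEntry[] = [
  { name: "send_invoice", permission_policy: "always_ask" },
  { name: "drop_table", permission_policy: "always_deny" },
];

// Returns undefined for a tool with no per-tool policy.
function policyFor(entries: ToolPolicyEntry[], tool: string): PermissionPolicy | undefined {
  return entries.find((entry) => entry.name === tool)?.permission_policy;
}
```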

## 0.3.300

- Fixed `importSessionToStore` skipping transcript rows that contain a Unicode line or paragraph separator (U+2028, U+2029) on Node 24 and Bun
- Fixed a background subagent's final report in auto mode being joined into one turn with another message from the same subagent; the report now always runs as its own turn
- Fixed `rewind_conversation` with `interrupt_if_running` stopping the running turn before refusing with "unseen later turn"
- Reverted `canUseTool` options carrying `suppressAlwaysAllowRule: true` for connector tools that an organization set to require approval (added in 0.3.292)
- Improved the browser SDK bundle (`@anthropic-ai/claude-agent-sdk/browser`): 40% smaller to download, by no longer bundling a Node `crypto` polyfill
- Changed `thinking: { type: 'disabled' }` and `maxThinkingTokens: 0` to run as adaptive thinking on models that can't turn thinking off
- Changed `updatedInput` from `PreToolUse` and `PermissionRequest` hook callbacks: it is now validated like Claude's own input and unknown keys are dropped; `canUseTool` is unchanged
- Updated to parity with Claude Code v2.1.300
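
The U+2028 and U+2029 case can affect any code that reads transcripts itself: `JSON.stringify` leaves these characters unescaped, so a reader that treats them as line breaks cuts a row in two. A minimal sketch, assuming one JSON value per line; it illustrates the pitfall and is not the SDK's fix.

```typescript
// Hypothetical reader: split only on LF or CRLF, never on U+2028 or U+2029.
function parseJsonLines(text: string): unknown[] {
  return text
    .split(/\r?\n/)
    .filter((line) => line.trim() !== "")
    .map((line) => JSON.parse(line));
}

// Two rows; the first holds a raw line separator inside a string value.
const transcript = [{ text: "a\u2028b" }, { text: "c" }]
  .map((row) => JSON.stringify(row))
  .join("\n");

const rows = parseJsonLines(transcript);
```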

## 0.3.299

- Added an optional `nextFireAt` (epoch ms of the next run) to the CronCreate and CronList tool outputs
- Added `property_order` to the `elicitation` control request: a form's field names in the order the MCP server listed them, for hosts whose transport keeps no JSON object key order
- Fixed `rewind_conversation` answering "target not found" for a message stopped during its prompt hooks or plugins: until a reply or input follows, it answers `rewound: true` with a null `prefillText`
- Fixed in-process SDK MCP servers named `constructor` or `toString` being silently dropped when a `prewarm()` process is claimed with `SpareProcess.claim()`
- Fixed queued user messages with content-block arrays running together without a line break when merged into one turn
- Fixed `origin.body` on a user message that merges several queued peer messages (from other sessions or agents) carrying only the first message's text; it is now omitted
- Changed `initialize`, `mcp_set_servers` and `claim_session` to refuse the reserved MCP server names `__proto__`, `__defineGetter__`, `__defineSetter__`, `__lookupGetter__`, `__lookupSetter__`
- Updated to parity with Claude Code v2.1.299
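
Names such as `constructor`, `toString` and `__proto__` collide with members that every plain JavaScript object inherits. A minimal sketch of a host-side registry that accepts the first two and refuses the reserved names listed above; the registry and helper are hypothetical.

```typescript
// The names that `initialize`, `mcp_set_servers` and `claim_session` refuse.
const RESERVED_SERVER_NAMES = new Set([
  "__proto__",
  "__defineGetter__",
  "__defineSetter__",
  "__lookupGetter__",
  "__lookupSetter__",
]);

// A Map has no inherited keys, whereas `"constructor" in {}` is true.
function addServer<T>(servers: Map<string, T>, serverName: string, config: T): void {
  if (RESERVED_SERVER_NAMES.has(serverName)) {
    throw new Error(`Reserved MCP server name: ${serverName}`);
  }
  servers.set(serverName, config);
}
```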

## 0.3.298

- Updated to parity with Claude Code v2.1.298

## 0.3.297

- Updated to parity with Claude Code v2.1.297

## 0.3.296

- Added `claude_code_version` to the `initialize` control response so clients know the CLI version before the first turn
- Added `autoCompactWindow` to `AgentDefinition`, so a subagent can auto-compact earlier than the main conversation's window
- Fixed the `sandbox` option discarding an inline `settings.sandbox` block: the two now merge, the option's values win, and deny and credential lists from both sides are combined
- Changed the default limit on MCP tool descriptions sent up front and on MCP server instructions, in-process SDK servers included, from 2,048 to 4,096 characters
- Changed permission answers that arrive after a restart to be parsed like live ones: over 4,096 `updatedPermissions` entries count as a denial, and a malformed list is ignored as a whole
- Updated to parity with Claude Code v2.1.296
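
The `sandbox` merge rule can be sketched as follows, using a few of the sandbox settings keys.

```typescript
// A subset of the sandbox keys.
interface SandboxBlock {
  enabled?: boolean;
  filesystem?: { denyRead?: string[]; denyWrite?: string[] };
  credentials?: { files?: unknown[]; envVars?: unknown[] };
}

// Combine two lists.
function combine<T>(first: T[] = [], second: T[] = []): T[] {
  return [...first, ...second];
}

function mergeSandbox(fromSettings: SandboxBlock, fromOption: SandboxBlock): SandboxBlock {
  return {
    // Spread order makes the option's values win over the settings block.
    ...fromSettings,
    ...fromOption,
    // Deny and credential lists are combined rather than replaced.
    filesystem: {
      denyRead: combine(fromSettings.filesystem?.denyRead, fromOption.filesystem?.denyRead),
      denyWrite: combine(fromSettings.filesystem?.denyWrite, fromOption.filesystem?.denyWrite),
    },
    credentials: {
      files: combine(fromSettings.credentials?.files, fromOption.credentials?.files),
      envVars: combine(fromSettings.credentials?.envVars, fromOption.credentials?.envVars),
    },
  };
}
```

Combining the lists means that passing the option cannot silently remove a deny entry set in `settings.sandbox`.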

## 0.3.295

- Added `overageEnabled` to `SDKRateLimitInfo`: on usage-limit warnings, whether the account has extra usage turned on
- Fixed an MCP server added with `mcp_set_servers` sometimes keeping an outdated tool list when another server in the same request connected later
- Fixed assistant text blocks losing their `citations` in streamed responses
- Fixed Claude being told "disabled by the user" about an in-process MCP server that was switched off with `toggleMcpServer()`
- Fixed `rate_limit_event` with status `allowed_warning` omitting `overageStatus`, `overageResetsAt` and `overageDisabledReason`, which `allowed` and `rejected` events already carry
- Changed MCP tool descriptions the model loads through tool search, including those from in-process SDK servers, to be cut at 16,384 characters instead of 2,048
- Changed a permission answer whose `updatedPermissions` holds over 4,096 updates, rules and directories to count as a denial
- Changed `tool_result_meta[].non_execution_kind` to be absent when a mod withheld the result of a tool that ran without error; it was `permission-rule`
- Changed `pasted_content` on user messages to be ignored when it holds over 1,000 entries and blocks in total
- Changed how the SDK passes option values to Claude Code: the values of its named options are now sent in the same argument as their flag (`--flag=value`)
- Changed `tool_use_result` for MCP Apps tools: `structuredContent` or `_meta` over 8,388,608 JSON characters is left off, and `_meta.ui` with no `ui://` resource no longer lifts the ordinary caps
- Changed `tool_use_result` for MCP tools: when a long result is saved to a file, or is cut because it could not be saved, the text kept past 500,000 characters is dropped, with a note of how much was dropped
- Changed `tool_use_result` for MCP tools: a result `_meta` over 1,048,576 JSON characters is left off, except for SDK-server tools; text blocks' `_meta` is also left off when it totals over 65,536
- Updated to parity with Claude Code v2.1.295
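
The `--flag=value` change matters to wrapper scripts that inspect the arguments the SDK passes to Claude Code. A minimal sketch of a reader that accepts both forms; `readFlag` is a hypothetical helper.

```typescript
// Hypothetical helper: read a flag's value from `--flag=value` or `--flag value`.
function readFlag(args: string[], flag: string): string | undefined {
  for (let i = 0; i < args.length; i++) {
    // Slice after the first "=" so values that contain "=" stay intact.
    if (args[i].startsWith(`${flag}=`)) return args[i].slice(flag.length + 1);
    if (args[i] === flag) return args[i + 1];
  }
  return undefined;
}
```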

## 0.3.294

- Updated to parity with Claude Code v2.1.294

## 0.3.293

- Added an optional `subagent_type` to `background_tasks_changed` task entries, so hosts can name each subagent's type without pairing with `task_started`
- Updated to parity with Claude Code v2.1.293

## 0.3.292

- Added `agent_id` to the `assistant` and `user` messages a subagent produces; it equals the `task_id` on that subagent's task events and stays the same when the subagent is resumed
- Added `parent_task_id` to `task_started` events and `background_tasks_changed` entries, naming the subagent task that launched a task
- Added `run_id` to background task events and `origin.runId` to task notifications, so a host can tell a resumed task's runs apart
- Added typed `sections` and `notes` to the `ListAgents` tool's `tool_use_result`, so hosts can list agents without parsing its text
- Added `recipient_kind` to SendMessage `tool_use` inputs on assistant messages, and made their top-level `approve` always a boolean, so hosts no longer infer either from the raw input
- Added two optional fields to the `ReadNotifications` tool output: `read_at`, when the tool read the session's queued notifications, and `arrived_at` on each notification, when it reached the session
- Fixed subagents with a declared auto permission mode having their tool calls decided by the auto-mode classifier instead of the `canUseTool` callback when auto mode is unavailable
- Changed `background_tasks_changed` for a finishing background task to arrive after that task's `task_updated` and `task_notification`
- Changed `canUseTool` options to carry `suppressAlwaysAllowRule: true` for connector tools that an organization set to require approval, so hosts can hide their "always allow" choice
- Updated to parity with Claude Code v2.1.292
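
With `parent_task_id`, a host can rebuild which subagent launched which task. A minimal sketch that treats a missing field or an unrecognized parent ID as no parent; the entry shape is simplified and the helper name is hypothetical.

```typescript
// Subset of a `task_started` event or `background_tasks_changed` entry.
interface TaskEntry {
  task_id: string;
  parent_task_id?: string; // absent, for example, when the main thread launched the task
}

// Return the chain of task ids from the highest known ancestor down to the given task.
function taskChain(tasks: TaskEntry[], taskId: string): string[] {
  const parents = new Map<string, string | undefined>();
  for (const task of tasks) parents.set(task.task_id, task.parent_task_id);

  const chain: string[] = [];
  let current: string | undefined = taskId;
  // The `has` check treats an unrecognized id as no parent.
  // The `includes` check stops the walk if the data ever contains a cycle.
  while (current !== undefined && parents.has(current) && !chain.includes(current)) {
    chain.unshift(current);
    current = parents.get(current);
  }
  return chain;
}
```

Since `agent_id` equals the subagent's `task_id`, the same function can place a subagent's messages in the tree.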

## 0.3.291

- Updated to parity with Claude Code v2.1.291

## 0.3.290

- Added an optional `offset` field to the WebFetch tool input for reading on through long pages
- Fixed failed Claude in Chrome tool calls dropping the result's `_meta`: when the result has one, `tool_use_result` is now `{ content, _meta }`, as for other MCP tools
- Fixed deny and ask rules missing `toolAliases` tools when written with a wildcard (`Bash*`), a match-all pattern (`Bash(**)`, also on the mapped name), or an input field also in `disallowedTools`
- Fixed a user message sent again under the same `uuid` being replayed (`--replay-user-messages`) while the first copy still waited for its turn; its replay now comes when a turn takes it
- Fixed `includePartialMessages` streams leaving a message without `message_stop` when the stream was cut, interrupted or fell back to non-streaming
- Changed `user_message_uuid`, `user_message_uuids` and `resume_reason` to also be set on a turn a restarted worker resumes from a permission answer or from tool calls still in flight
- Updated to parity with Claude Code v2.1.290

## 0.3.289

- Updated to parity with Claude Code v2.1.289

## 0.3.288

- Updated to parity with Claude Code v2.1.288

## 0.3.287

- Added optional remote-session latency fields (`first_text_post_queue_wait_ms`, `first_text_post_queued_behind`) to the success result message
- Fixed `includePartialMessages` streams sending a cut-short reply's `message_stop` late or never, so apps could show the reply as still in progress
- Fixed the error for a revoked claude.ai login, which now reads "Failed to authenticate: OAuth token revoked" instead of a generic or "does not have access" message
- Fixed a tool call to an in-process MCP server being left waiting after `toggleMcpServer()` disabled the server or `setMcpServers()` removed it
- Fixed `commands_changed` arriving before `init`, or twice, at session start: the `initialize` response now includes commands registered at startup
- Changed `tool_use_result` for a WebFetch or WebSearch call that steps aside for a priority "now" message to `{ detachedToolCall: true }`; the result follows in a later turn
- Changed `tool_use_result` for MCP tools: `structuredContent` over 1,048,576 JSON characters is left off and `structuredContentOmitted: true` set, except for SDK-server and MCP Apps tools
- Updated to parity with Claude Code v2.1.287
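
Both `tool_use_result` changes add marker fields that a host should check before reading the payload. A minimal sketch, assuming the markers sit at the top level of `tool_use_result`; the category names and helper are hypothetical.

```typescript
type ResultKind = "pending" | "structured-omitted" | "complete";

// Hypothetical helper: classify a `tool_use_result` by its marker fields.
function classifyToolResult(result: unknown): ResultKind {
  if (typeof result !== "object" || result === null) return "complete";
  const markers = result as {
    detachedToolCall?: unknown;
    structuredContentOmitted?: unknown;
  };
  // The real result arrives in a later turn.
  if (markers.detachedToolCall === true) return "pending";
  // `structuredContent` exceeded the size cap and was left off.
  if (markers.structuredContentOmitted === true) return "structured-omitted";
  return "complete";
}
```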

## 0.3.286

- Added the `initialize` response field `sdk_mcp_manifests_parked` and the `system/init` capabilities `sdk_mcp_manifests` and `sdk_mcp_tools_list_changed`
- Fixed foreground subagents sometimes not receiving the task-tracking tools listed in `tools` or `allowedTools`
- Fixed an SDK MCP server listing no tools when one tool's schema cannot be converted to JSON Schema; that tool is now left out with a warning naming it
- Fixed `toggleMcpServer()` not disconnecting, and failing to re-enable, an in-process MCP server created with `createSdkMcpServer()`, except one named `claude-in-chrome`
- Changed a person's priority `now` message to move running shell commands, agents and MCP calls to the background and join the running turn instead of stopping it
- Changed the TypeScript Agent SDK to leave an omitted `permissionMode` to Claude Code, so a settings `defaultMode` now applies and, on third-party providers or with telemetry off, the session starts in auto mode like `claude -p`; pass `permissionMode: 'default'` for manual approvals
- Updated to parity with Claude Code v2.1.286

## 0.3.285

- Added an optional `read.title` (the artifact's stored title) to the Artifact tool's structured read result
- Added `provider_not_allowed` to `startup_failure_reason` and `allowedProviders` to the `Settings` type
- Fixed sessions with `CLAUDE_CODE_FORK_SUBAGENT=1`: a subagent's own Agent call now runs in the foreground, so the subagent gets the child's result
- Fixed `getSessionMessages()` leaving out a message sent while Claude was working when the process stopped before the reply, or when another prompt followed it with no reply in between
- Fixed `toggleMcpServer(name, false)` leaving the connection open for a server that had not yet connected when the session started, or whose config was edited after it connected
- Fixed `rewind_conversation` leaving a backgrounded MCP tool call running after the message that started it was removed
- Changed Bash/PowerShell `timeout` to bound a `run_in_background` command (was ignored; default 30 min, max 2 h); the `stopped` task notification for a stop at that limit says why
- Changed `getSubagentMessages()` to also return the messages a subagent read while it ran, such as a message sent to it; `offset` and `limit` count these rows
- Updated to parity with Claude Code v2.1.285

## 0.3.284

- Added a renamed skill's directory name to its `SlashCommand` `aliases` when the name is plain and Claude Code ships no command by that name
- Added `applied.ultracodeAvailable` and `applied.ultracodeRequested` to `getSettings()`: whether this session can run Ultracode, and whether it is requested, independent of whether it is in effect
- Fixed `forkSession()` copies reading back the wrong history when cut at a progress row or fork briefing after a rewind, or when the session was compacted with some messages kept
- Fixed `getSessionMessages()` leaving out messages from other agents, sessions and channels that the CLI transcript shows
- Fixed `{ decision: 'block' }` returned by Elicitation and ElicitationResult hook callbacks being ignored; it now declines the MCP elicitation
- Fixed `query()` closing stdin before a follow-up turn woken by a finished background agent, which failed that turn's hooks, `canUseTool` and SDK MCP calls with "Stream closed"
- Changed the first turn to still wait up to 2 seconds for connecting MCP servers named in `allowedTools` or by an `mcp_tool` hook, even with `CLAUDE_CODE_MCP_STARTUP_WAIT_MS` set to `0`
- Changed `applyFlagSettings({ ultracode: true })` to keep the current effort level instead of switching to `xhigh`; an `effortLevel` that changes the level without `ultracode` turns Ultracode off
- Updated to parity with Claude Code v2.1.284

## 0.3.283

- Added `plugin_errors` to the `SDKSystemMessage` type (`system/init`), including `path` for a `--plugin-dir` entry that did not load
- Fixed `getSessionMessages()` returning, and `forkSession()` copying, a rewound-away branch when the newest branch ends at a meta row or a local command's rows
- Changed stream-json output to include warnings and notices raised during a turn as `system/informational` messages; it previously dropped them
- Changed the `set_max_thinking_tokens` control request: omitting `max_thinking_tokens` now leaves the session's thinking budget unchanged; send `null` to reset it to the session default
- Updated to parity with Claude Code v2.1.283
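
The `set_max_thinking_tokens` request now distinguishes three cases: omitted, `null` and a number. A minimal sketch of that rule with hypothetical names.

```typescript
// Assumed subset of the control request.
interface ThinkingRequest {
  max_thinking_tokens?: number | null;
}

// Hypothetical helper: compute the budget after the request is applied.
function nextBudget(current: number, sessionDefault: number, request: ThinkingRequest): number {
  const value = request.max_thinking_tokens;
  if (value === undefined) return current; // omitted: unchanged
  if (value === null) return sessionDefault; // null: reset to the default
  return value;
}
```

`JSON.stringify` drops properties whose value is `undefined`, so a client that used `undefined` to reset the budget needs to send `null` instead.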

## 0.3.282

- Added support for `strictKnownMarketplaces` and `blockedMarketplaces` in host-supplied `managedSettings`: the allowlist applies only where admin policy sets none; the blocklist adds to the admin's
- Added `@anthropic-ai/claude-agent-sdk/core`, a smaller entry point for apps that bundle the SDK (query, MCP tool helpers, session mutations, `resolveSettings`); it uses your installed zod and MCP SDK
- Added `prewarm()` and `SpareProcess.claim()` (alpha): start a Claude Code process before its session is known and bind it to a folder and its per-session options later
- Fixed `readMcpResource()` relaying content `_meta` keys under the CLI-reserved `com.anthropic/` prefix; they are now dropped, as for tool results
- Updated to parity with Claude Code v2.1.282
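
The two marketplace lists combine with admin policy in different ways. A minimal sketch; the helper name is hypothetical.

```typescript
// Entries are source objects, such as { source: 'github', repo: 'untrusted-org/*' }.
type MarketplaceSource = { source: string; [key: string]: unknown };

interface MarketplacePolicy {
  strictKnownMarketplaces?: MarketplaceSource[];
  blockedMarketplaces?: MarketplaceSource[];
}

function effectivePolicy(admin: MarketplacePolicy, host: MarketplacePolicy): MarketplacePolicy {
  return {
    // The host allowlist applies only when the admin sets none.
    strictKnownMarketplaces: admin.strictKnownMarketplaces ?? host.strictKnownMarketplaces,
    // The host blocklist adds to the admin's.
    blockedMarketplaces: [
      ...(admin.blockedMarketplaces ?? []),
      ...(host.blockedMarketplaces ?? []),
    ],
  };
}
```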

## 0.3.281

- Added optional `trigger`, `user_message_uuid` and `timestamp` fields to the `conversation_reset` message so clients can tell what reset the conversation, match a `/clear` to its message, and show when the reset happened
- Fixed permission and dialog callbacks still being invoked for requests that arrived after `close()`
- Fixed control requests issued after a query closed hanging or leaking, and permission prompts that could not be cancelled after a cancelled request was redelivered
- Fixed `session_state_changed` staying at `requires_action` after an overlapping permission prompt and sandbox network-access prompt were both answered
- Improved SDK package size and load time: `sdk.mjs` no longer bundles unused dependencies (1.47 MB → 0.97 MB)
- Improved startup time for `query()` sessions with in-process MCP servers (`createSdkMcpServer`) by running their handshake inside the SDK; `initialize` may now wait up to 250 ms for them
- Improved SDK session start-up: the CLI now answers the host's `initialize` request before starting its background start-up work
- Changed the `Settings` type's `attribution` field to `boolean | {...}`; TypeScript code that reads `attribution.commit` from returned settings must narrow the type first
- Updated to parity with Claude Code v2.1.281
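
The narrowing that `attribution.commit` now needs can be done with a `typeof` check. A minimal sketch, assuming `commit` is an optional string; the object form's other fields are left out and the helper name is hypothetical.

```typescript
// Assumed subset of `Settings`; the real object form may have more fields.
interface AttributionSettings {
  attribution?: boolean | { commit?: string };
}

// Narrow to the object form before reading `commit`.
function commitAttribution(settings: AttributionSettings): string | undefined {
  const { attribution } = settings;
  return typeof attribution === "object" ? attribution.commit : undefined;
}
```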

## 0.3.280

- Added optional `fireReason` to the task-notification `SDKMessageOrigin`; a local host's declared scheduled-task fire is honored only in a process it started with `CLAUDE_CODE_HOST_SCHEDULED_RUN=1`
- Added the `verbatimPrompts` option: prompts are delivered as written, with no `@path` expansion, no slash-command dispatch and, on current CLIs, no ambient attachments with the prompt (Claude Code 2.1.248+)
- Added `_meta` to `mcpServerStatus()` tool entries, carrying a tool's MCP Apps `ui` metadata so a host can find its `ui://` resource
- Added `readMcpResource()` (alpha) to read an MCP Apps `ui://` resource from an MCP server that Claude Code connected
- Improved `askSideQuestion()`: asked while a turn is running, it now sees that turn (its prompt, replies and finished tool results so far) instead of only the last completed turn
- Improved unattended retry (`CLAUDE_CODE_RETRY_WATCHDOG`): a usage-limit wait emits `rate_limit_event` (`rejected`, `resetsAt`) as it begins; `api_retry` heartbeats continue while subagent work waits
- Changed `session_state_changed` events (`CLAUDE_CODE_EMIT_SESSION_STATE_EVENTS=1`) to report `requires_action` while an MCP elicitation waits on the user, as for permission prompts
- Changed headless sessions to cancel an MCP server's pending form question when the tool call that triggered it ends
- Updated to parity with Claude Code v2.1.280

## 0.3.279

- Updated to parity with Claude Code v2.1.279

## 0.3.278

- Updated to parity with Claude Code v2.1.278

## 0.3.277

- Added an optional `builtin` field to `SlashCommand`, set when a command is built into Claude Code
- Added `pasted_content` to `SDKUserMessage`: text the user pasted rather than typed, appended after the typed prompt
- Added optional remote-session latency fields (`first_text_post_ms`, `first_text_post_wall_ms`, `first_stream_post_queue_wait_ms`, `first_stream_post_queued_behind`) to the success result message
- Added `'userSettings'` as an `updateSettings()` source; it accepts only `effortLevel`, which is saved for the session's current model the same way `/effort` saves it
- Fixed a resumed or forked session's `total_cost_usd`, `modelUsage` and `get_usage` totals starting at zero instead of continuing from the earlier turns (`maxBudgetUsd` is unchanged)
- Changed `SDKUsageReport` usage rows to always carry `severity` and `is_active`: the report relays only rows from a live server reply, and none while the usage fetch is failing
- Updated to parity with Claude Code v2.1.277
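
Because resumed totals now continue from earlier turns, a host that wants per-turn cost can diff consecutive totals against the value it last saw. A minimal sketch, assuming `total_cost_usd` is a running total and that the host stored the pre-resume value itself; `turnCosts` is a hypothetical helper.

```typescript
// Hypothetical helper. Assumption: each entry is a cumulative `total_cost_usd`,
// and `baselineUsd` is the last total the host saw before resuming.
function turnCosts(baselineUsd: number, totalsUsd: number[]): number[] {
  let previous = baselineUsd;
  return totalsUsd.map((total) => {
    const delta = total - previous; // cost added by this turn alone
    previous = total;
    return delta;
  });
}

// A session resumed at $1.00 that then reports $1.50 and $2.25.
const perTurn = turnCosts(1, [1.5, 2.25]); // [0.5, 0.75]
```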

## 0.3.276

- Updated to parity with Claude Code v2.1.276

## 0.3.275

- Fixed a deferred tool call's result being emitted with internal keys such as `toolUseResult` instead of `tool_use_result` when the tool re-runs at the start of a resumed turn
- Fixed `getSessionMessages()` and `forkSession()` sometimes missing a turn's assistant message when called right after the turn's `result` message
- Fixed `forkSession({ upToMessageId })` rejecting a client-supplied `SDKUserMessage.uuid` that is not in UUID format
- Fixed `forkSession` rejecting the id that `getSessionMessages` returns for a message sent while Claude was working, and a fork showing a re-run prompt twice
- Fixed `getSessionMessages()` omitting a task notification or other queued message that Claude read while running a tool; it now comes back where Claude read it
- Updated to parity with Claude Code v2.1.275

## 0.3.274

- Added `startup_failure_reason` to the error result a stream-json run writes before exiting on a known startup failure
- Added `mcpServer: {name, source}` to `canUseTool` options, `mcp_server` to tool hook inputs, and `source` to MCP server status rows, so hosts can key trust on `source === "sdk"`
- Added `CLAUDE_CODE_MCP_STARTUP_WAIT_MS` (pass via `env`) to bound or disable (`0`) the first-turn wait for MCP servers that are still connecting
- Added `CLAUDE_CODE_EMIT_STARTUP_TIMING=1` for stream-json hosts: the session's first `system/init` then carries the per-phase `startup_timing` breakdown that cloud sessions already emit
- Fixed `getSessionMessages()` omitting a message the user sent while Claude was running a tool; it now comes back as a user message where Claude read it
- Fixed missing `origin: {kind: 'task-notification'}` on the replayed user message when a background task finishes during a running turn (`--replay-user-messages`)
- Improved startup: the first turn no longer waits up to 2s for still-connecting MCP servers from settings files or plugins whose tools are deferred by tool search; `options.mcpServers` servers are still awaited
- Changed queued background-task completions to share one model call: each still gets its own `result`, but all except the last are empty, with `num_turns: 0`
- Updated to parity with Claude Code v2.1.274
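
A minimal sketch of keying trust on `source === "sdk"` inside a `canUseTool` callback. `PermissionContext` and `isHostProvidedTool` are hypothetical, and it is an assumption that `mcpServer` is absent for non-MCP tools.

```typescript
// Hypothetical subset of the `canUseTool` options.
// Assumption: `mcpServer` is omitted for tools that do not come from MCP.
interface PermissionContext {
  mcpServer?: { name: string; source: string };
}

// Hypothetical helper: trusts a tool by where its server came from, not by name.
function isHostProvidedTool(context: PermissionContext): boolean {
  return context.mcpServer?.source === "sdk";
}
```

Checking `source` rather than `name` avoids trusting a server from another source that happens to share a name with one of the host's own.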

## 0.3.273

- Added a `usage_report` sibling (`SDKUsageReport`: session totals, the plan's usage rows as the server sends them, extra usage) on the assistant message that delivers a headless `/usage` result
- Added `reason: "worker_restart"` to `task_notification` messages when a background task was stopped by a worker process restart
- Added a one-line transcript notice when the SDK host's `Stop` or `SessionStart` hook callback times out, shown once until the host answers again
- Fixed a `Stop`, `SubagentStop` or `SessionStart` hook callback that exceeds its timeout being reported as a hook failure and discarding other hooks' decisions; it now counts as no decision
- Fixed the browser SSE transport dropping the live slash-command list update (`system/commands_changed`)
- Updated to parity with Claude Code v2.1.273

## 0.3.272

- Updated to parity with Claude Code v2.1.272

## 0.3.271

- Added optional `omitClaudeMd` to `AgentDefinition` in the `agents` option, so a subagent can run without user, project and local CLAUDE.md files; managed policy files still load
- Fixed `listSessions`, `getSessionMessages` and `getSessionInfo` with `dir` on Windows not finding sessions for a directory on a mapped network drive or SUBST drive
- Fixed `sessionStore` resume losing the global config when it is stored under the legacy `.config.json` name or an OAuth-suffixed file name
- Removed `persistent` from the `MonitorInput` tool type
- Updated to parity with Claude Code v2.1.271

## 0.3.270

- Updated to parity with Claude Code v2.1.270

## 0.3.269

- Changed `user_message_uuid`, `user_message_uuids` and `resume_reason` to be stamped on a turn's first complete assistant message as well as its first stream event when partial messages are on
- Fixed `result.permission_denials` omitting Read, Edit and Write calls blocked by a path-scoped deny rule
- Fixed interrupts and permission responses being delayed while a host-started MCP server OAuth sign-in waited on a slow authorization server
- Fixed missing `tool_use_id` on `task_started` / `task_notification` when the CLI resumes a background subagent on its own; they now carry the agent's last call id
- Changed plan mode to route writes through `canUseTool` even when `allowDangerouslySkipPermissions` is set; the flag now only enables switching to `bypassPermissions` later
- Updated to parity with Claude Code v2.1.269

## 0.3.268

- Added `result_index` to result messages: the result's position in delivery order within the run, starting at 0
- Added `local_command` to the result message of a turn that ran a slash command without entering the model loop, carrying the command's name
- Added `hold_on_cache_impact` to the `reload_plugins` control request (`Query.reloadPlugins({ holdOnCacheImpact: true })`): holds a reload that would invalidate the session's prompt cache
- Added `resume_reason` to assistant, stream-event and result messages, set only on the automatic re-run of a turn interrupted by a host restart
- Added `kind` (`used`, `free`, `buffer`, `deferred`) to each category in the `get_context_usage` control response, matching the `/context` result's `context_usage` rows
- Added optional `defaultToNo` and `suppressAlwaysAllowRule` hints to `canUseTool` options: the prompt should open on its decline option, or offer no persistent "always allow" choice
- Changed `setModel()` to confirm a model id the CLI doesn't know locally with the API the first time a session uses it, instead of refusing it as unrecognized
- Changed `user_message_uuid` on the automatic re-run of an interrupted turn to name that turn's last user prompt
- Changed the `initialize` success response to always include `pending_permission_requests` (empty when nothing is pending), so clients can distinguish "nothing pending" from an older CLI that omits the field
- Changed the task-tracking tools (`TaskCreate`/`TaskGet`/`TaskUpdate`/`TaskList`, `TodoWrite`) to be default tools only on Claude 3.x, Opus 4.0–4.7, Sonnet 4.0–4.6 and Haiku 4.5; on other models, list them in `tools`/`allowedTools`
- Updated to parity with Claude Code v2.1.268
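
A sketch of the distinction that the `pending_permission_requests` change makes possible. `InitializeSuccess`, `pendingState` and the state labels are hypothetical, and the element type is left as `unknown` because it is not described here.

```typescript
// Hypothetical subset of the `initialize` success response.
// Assumption: older CLIs may omit the field.
interface InitializeSuccess {
  pending_permission_requests?: unknown[];
}

// Hypothetical helper with illustrative labels.
function pendingState(reply: InitializeSuccess): "older-cli" | "none" | "pending" {
  const pending = reply.pending_permission_requests;
  if (pending === undefined) return "older-cli"; // field missing entirely
  return pending.length === 0 ? "none" : "pending";
}
```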

## 0.3.267

- Added `getCcrEvent(query, message)` and `getSseLastSequenceNum(query)` to the browser SDK's SSE transport, plus `fromSequenceNum`, `onCatchUpTruncated` and `onDeliveryUpdate` SSE options
- Changed `systemPrompt` recording to default on for custom prompts and appends (a mid-session prompt change takes effect at the next compaction); pass `snapshot: false` to keep per-request rendering
- Updated to parity with Claude Code v2.1.267

## 0.3.266

- Updated to parity with Claude Code v2.1.266

## 0.3.265

- Added `user_message_uuid` and `user_message_uuids` to the first reply and the result of a synthetic turn (for a message sent with `isSynthetic: true` and a `uuid`), naming the message that started it
- Added `user_message_uuid` and `user_message_uuids` to the first reply and the result of a turn Claude Code started itself, such as a resume, naming the messages you sent that it picked up mid-turn
- Fixed `user_message_uuid` missing from the success result of a turn that sent no API request, such as a slash command
- Fixed multi-turn sessions resetting the shell working directory to the `cwd` option at each new user message; a `cd` made by the agent now persists across turns, as in the interactive app
- Changed `user_message_uuid` to be set on the first reply each time the message a turn is answering changes, instead of on a single reply frame per turn
- Updated to parity with Claude Code v2.1.265

## 0.3.264

- Updated to parity with Claude Code v2.1.264

## 0.3.263

- Updated to parity with Claude Code v2.1.263

## 0.3.262

- Updated to parity with Claude Code v2.1.262

## 0.3.261

- Added `pluginDelivery: 'initialize'` to send `plugins` over stdin so the launch command line no longer grows with the plugin count (fixes Windows start failures with many plugins)
- Fixed `query()` throwing "Object not disposable" in runtimes without a native `Symbol.dispose`, such as Node ≤22 `vm` contexts (Jest's `node` environment, vitest `vmThreads`/`vmForks`) and Node <18.18
- Updated to parity with Claude Code v2.1.261

## 0.3.260

- Added optional `user_message_uuid` to `thinking_tokens` system messages, linking thinking progress to the user message that triggered the turn
- Added optional `first_content_frame_ms`, `first_stream_post_ms`, `first_stream_post_ack_ms` and `first_stream_post_wall_ms` fields to the success result message for remote-session latency breakdowns
- Fixed `managedSettings` `disableAutoMode: "disable"` (either spelling) being dropped by the restrictive-only filter instead of turning auto mode off for the spawned session
- Fixed `rewindFiles()` reporting success when no files could be restored (for example when checkpoint backups are missing); it now fails
- Changed `error_max_structured_output_retries` results to append the last `StructuredOutput` tool error; validation errors now name the offending key, allowed values, and actual length or count
- Changed `rate_limit_event` to also re-emit during an exceeded window on repeat 429s (about once per 30 seconds per limit window), so stream consumers can refresh stale rate-limit state
- Updated to parity with Claude Code v2.1.260

## 0.3.259

- Added `user_message_uuids` beside `user_message_uuid` on a turn's first reply frame and result: every user message the turn answered, so a reply to several merged messages can be matched to each
- Added `permissionPrompts: 'none'` option to auto-deny permission prompts in sessions with nobody to answer them, without disabling auto mode's classifier
- Updated to parity with Claude Code v2.1.259
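
A minimal sketch of matching a reply to every message it answered, falling back to the singular field when the plural one is absent. `ReplyFrame` and `answeredMessages` are hypothetical names, and treating both fields as optional is an assumption.

```typescript
// Hypothetical subset of a reply frame or result; both fields assumed optional.
interface ReplyFrame {
  user_message_uuid?: string;
  user_message_uuids?: string[];
}

// Hypothetical helper: lists the user messages a frame answers.
function answeredMessages(frame: ReplyFrame): string[] {
  if (frame.user_message_uuids) return frame.user_message_uuids; // covers merged messages
  return frame.user_message_uuid ? [frame.user_message_uuid] : [];
}
```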

## 0.3.258

- Updated to parity with Claude Code v2.1.258

## 0.3.257

- Added `thinkingTokens` to `ModelUsage` (a subset of `outputTokens`), and fixed result-message `usage.output_tokens_details.thinking_tokens` reporting 0 instead of the session's real count
- Added `tool_use_result.resourceLinks` on user messages carrying MCP tool results: the `resource_link` blocks the tool returned, so hosts can render returned files without parsing the result text
- Added optional `resource_links` to `task_notification` for an auto-backgrounded MCP tool call that completed, listing the files it returned by reference; join to the call via `tool_use_id`
- Fixed `mcp_reconnect` and `mcp_toggle` acting on a same-named `.mcp.json` / `~/.claude.json` server instead of the `--mcp-config` or `mcp_set_servers` one
- Fixed `mcp_toggle` disable also removing the tools of a sibling MCP server whose name extends the disabled one's (disabling `foo` dropped `foo__bar`'s tools)
- Changed `mcp_set_servers` to also list a server whose connection attempt throws under `added` (with a `failed` row in `mcp_status`), not only under `errors`
- Changed Agent tool calls to emit the periodic `tool_progress` heartbeat (`heartbeat: true`) like other long tools; heartbeat frames never clear a `subagent_retry` indicator
- Fixed the browser SDK bundle (`@anthropic-ai/claude-agent-sdk/browser`) never streaming any messages on engines without native `Symbol.dispose` (Safari/iOS, Firefox ESR, older Chromium)
- Fixed a still-running background Bash task never receiving its final `task_notification` when a stream-json session ends (stdin closed) right after an interrupt
- Fixed `-p` giving up on a long-running background subagent without actually stopping it, so `background_tasks_changed` kept listing it and events for it arrived after its `stopped` notification
- Added `detail` option to `Query.getContextUsage()`: `'summary'` answers from the last response's usage and local estimates without per-category token-count API calls (default `'full'`)
- Updated to parity with Claude Code v2.1.257
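
A sketch of joining `resource_links` back to the originating call via `tool_use_id`. It assumes each link has a string `uri`; `TaskNotificationFrame` and `linksByCall` are hypothetical names.

```typescript
// Hypothetical subset of a `task_notification`. Assumption: links expose `uri`.
interface TaskNotificationFrame {
  tool_use_id?: string;
  resource_links?: { uri: string }[];
}

// Hypothetical helper: groups returned file URIs by the tool call that produced them.
function linksByCall(frames: TaskNotificationFrame[]): Map<string, string[]> {
  const byCall = new Map<string, string[]>();
  for (const frame of frames) {
    // Skip notifications that cannot be joined or returned no files.
    if (!frame.tool_use_id || !frame.resource_links) continue;
    const existing = byCall.get(frame.tool_use_id) ?? [];
    byCall.set(frame.tool_use_id, existing.concat(frame.resource_links.map((l) => l.uri)));
  }
  return byCall;
}
```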

## 0.3.256

- Updated to parity with Claude Code v2.1.256

## 0.3.255

- Updated to parity with Claude Code v2.1.255

## 0.3.254

- Updated to parity with Claude Code v2.1.254

## 0.3.253

- Updated to parity with Claude Code v2.1.253

## 0.3.252

- Updated to parity with Claude Code v2.1.252

## 0.3.251

- Updated to parity with Claude Code v2.1.251

## 0.3.250

- Updated to parity with Claude Code v2.1.250

## 0.3.249

- Updated to parity with Claude Code v2.1.249

## 0.3.248

- Added a per-server `timeout` for SDK-hosted MCP servers (`createSdkMcpServer({ timeout })`), overriding `MCP_TOOL_TIMEOUT` for that server's tool calls

## 0.3.247

- Added an optional `ambient` flag to `task_started`, `task_notification` and `background_tasks_changed` task entries so hosts can exclude housekeeping tasks from activity indicators
- Fixed the `permissionMode` on per-turn `system/init` frames reporting the mode at turn start instead of the live mode, so a mode switch right after submitting no longer sends a stale value
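
A minimal sketch of using `ambient` to keep housekeeping tasks out of an activity indicator. `TaskEntry` and `visibleTaskCount` are hypothetical, and treating a missing flag as "not ambient" is an assumption.

```typescript
// Hypothetical subset of a task entry. Assumption: a missing flag means not ambient.
interface TaskEntry {
  ambient?: boolean;
}

// Hypothetical helper: counts only the tasks a user should see as activity.
function visibleTaskCount(tasks: TaskEntry[]): number {
  return tasks.filter((task) => task.ambient !== true).length;
}
```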

## 0.3.246

- Added optional `user_message_uuid` to error result messages and to the first assistant message or `stream_event` of each turn, linking a reply or failure to the user message that triggered it
- Added `modelUsage[*].costBasis` (`'list' | 'managed' | 'unknown'`) reporting which price table each model's `costUSD` was computed from
- Added `modelPricing` support in the `managedSettings` option for hosts that set `CLAUDE_CODE_PROVIDER_MANAGED_BY_HOST`; an admin-managed settings source that sets `modelPricing` still wins
- Added `perTaskStopAffordance` option: when set, `interrupt()` aborts only the current turn and keeps background agents and workflows running; otherwise (and for one-shot string prompts) they stop

## 0.3.245

- Updated to parity with Claude Code v2.1.245

## 0.3.244

- Updated to parity with Claude Code v2.1.244

## 0.3.243

- Added optional `queued_turn_count` to result messages: the number of queued user sends still pending when the result was produced, so hosts know whether another turn and result will follow
- Fixed `mcp_status` reporting a remote MCP server as `connected` after its connection dropped; it now reports `pending` while reconnecting, then `connected` or `failed`
- Fixed managed `disableAllHooks` also disabling hook callbacks registered through the `hooks` option; they now keep running, matching `allowManagedHooksOnly`
- Changed Read tool PDF results: the `document` block (or page `image` blocks for `pages` reads) now arrives inside the `tool_result` content instead of as a separate `user` message after it
- Updated to parity with Claude Code v2.1.243
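
A sketch of where a consumer would now look for PDF output: inside the `tool_result` content rather than in a later `user` message. The simplified `ContentBlock` shape and the `pdfBlocks` helper are assumptions for illustration.

```typescript
// Simplified, hypothetical block shape; real blocks carry more fields.
interface ContentBlock {
  type: string;
  content?: ContentBlock[] | string;
}

// Hypothetical helper: collects `document` and `image` blocks nested in tool results.
function pdfBlocks(messageContent: ContentBlock[]): ContentBlock[] {
  const found: ContentBlock[] = [];
  for (const block of messageContent) {
    if (block.type !== "tool_result" || !Array.isArray(block.content)) continue;
    for (const inner of block.content) {
      if (inner.type === "document" || inner.type === "image") found.push(inner);
    }
  }
  return found;
}
```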

## 0.3.242

- Updated to parity with Claude Code v2.1.242

## 0.3.241

- Updated to parity with Claude Code v2.1.241

## 0.3.240

- Updated to parity with Claude Code v2.1.240

## 0.3.239

- `total_cost_usd` / `modelUsage.costUSD` now include the 1.1× US-only-inference (data residency) multiplier when the response reports `inference_geo: "us"`
- A result held back for background subagents in one-shot mode now reports `total_cost_usd`, `duration_api_ms` and `modelUsage` as of its release, not the turn-end snapshot
- Fixed `SYSTEM_PROMPT_DYNAMIC_BOUNDARY` in an array `systemPrompt` being sent to the model as literal text on Bedrock, Vertex, Foundry, and gateway providers
- A repeated `initialize` on a running process is now followed by a `background_tasks_changed` snapshot of the live background tasks, so reconnecting hosts see work that is still running
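
A worked sketch of the 1.1× multiplier, useful for cross-checking a host's own estimate. It assumes the multiplier applies per response to a base cost the host computes itself; `expectedCostUsd` is a hypothetical helper, not how the SDK computes cost.

```typescript
const US_INFERENCE_MULTIPLIER = 1.1;

// Hypothetical helper. Assumption: `baseUsd` is one response's cost before the multiplier.
function expectedCostUsd(baseUsd: number, inferenceGeo?: string): number {
  return inferenceGeo === "us" ? baseUsd * US_INFERENCE_MULTIPLIER : baseUsd;
}
```

Since the reported values already include the multiplier, a host should not apply it to them a second time.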

## 0.3.238

- Added `is_backgrounded` and `spawn_depth` to `task_started` events for subagent tasks (`is_backgrounded` also on background Bash tasks)
- Added `suppressOriginalPrompt` to `UserPromptExpansion` hook output, matching `UserPromptSubmit`
- Added `command_lifecycle` state `refused`: a cross-session peer message the session's receive-side policy declines now reports this terminal state instead of producing no lifecycle frames
- Fixed SDK hook callbacks silently not applying after a host re-sends `initialize` to an already-running CLI; the response now reports `hooks_applied`
- Fixed `CLAUDE_CODE_ENABLE_PROMPT_SUGGESTION=true` not keeping `prompt_suggestion` messages on when the account is near, but not over, its usage limit
- Changed `vcs_state_changed` push events to emit one event per pushed branch

## 0.3.237

- Updated to parity with Claude Code v2.1.237

## 0.3.236

- `PostToolUse` hooks can return `hookSpecificOutput.classifierContext`, a short host-asserted note about a tool call's result that the auto mode permission classifier reads alongside that result

## 0.3.235

- Updated to parity with Claude Code v2.1.235

## 0.3.234

- Removed the unused `bypass_permissions_disabled` value from the `ExitReason` type; it was never emitted, so runtime is unaffected, but TypeScript consumers with an explicit `case` branch get a compile error on upgrade
- Updated the `ApiKeySource` type to include the values `system/init` actually reports (`ANTHROPIC_API_KEY`, `apiKeyHelper`, `/login managed key`, `none`)
- `vcs_state_changed` events report the directory the shell finished in (an inner `cd` is reflected)
- A peer `origin` injected by the host may declare the sending session's permission class (`fromMode`) so a same-class message is delivered to a recipient that runs without asking
- `SDKSystemMessage` (`system`/`init`) gains an optional `effort` field: the session's applied effort level, or `null` when none is sent. Set on Remote Control bridge init frames

## 0.3.233

- Notification hooks now fire for pending permission prompts on the SDK path, matching the interactive REPL behavior
- Todo/task-tracking tools (`TaskCreate`/`TaskGet`/`TaskUpdate`/`TaskList`, `TodoWrite`) are no longer in the default tool surface on Opus 4.8, Sonnet 5, Fable 5, Mythos 5, and newer models; name them in the `tools` option or reference them in `allowedTools` (or set `CLAUDE_CODE_ENABLE_TODO_TOOLS=1`) to keep them
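
A minimal sketch of keeping the task-tracking tools on newer models by adding them to an existing tool list. The tool names come from the entry above; `withTodoTools` is a hypothetical helper.

```typescript
const TODO_TOOLS = ["TaskCreate", "TaskGet", "TaskUpdate", "TaskList", "TodoWrite"];

// Hypothetical helper: appends the task-tracking tools without duplicating entries.
function withTodoTools(toolNames: string[]): string[] {
  return Array.from(new Set(toolNames.concat(TODO_TOOLS)));
}

// The result could be passed as the `tools` option or as `allowedTools`.
const toolList = withTodoTools(["Read", "TodoWrite"]);
```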

## 0.3.232

- Subagent MCP `tool_result` frames whose result carries `_meta` now emit `tool_use_result` as `{ content, _meta }` (matching main-loop frames) instead of a bare value
- `/context` result messages now carry a structured `context_usage` payload (new `SDKContextUsage` type), so consumers can render the context-usage card without parsing the markdown table
- `vcs_state_changed` events now populate the `branch` field for push operations, sourced from the pushed ref

## 0.3.231

- Updated to parity with Claude Code v2.1.231

## 0.3.230

- Updated to parity with Claude Code v2.1.230

## 0.3.229

- Added `terminal_slash_commands` to the system init message so Remote Control clients can hide terminal-oriented commands
- Changed conversations whose messages alone exceed the API's 32 MB limit to end the turn with `terminal_reason` `"api_error"` instead of `"image_error"`; `StopFailure` `error_details` is `"request_body_over_limit: …"`

## 0.3.228

- Agent tool results (`AgentOutput`): `usage.output_tokens_details` is now carried through

## 0.3.227

- Updated to parity with Claude Code v2.1.227

## 0.3.226

- Updated to parity with Claude Code v2.1.226

## 0.3.225

- Fixed background subagents in headless/SDK sessions never resuming when a background shell command or Monitor they left running completed, so the subagent never saw the result

## 0.3.224

- Added `crossSessionInbound` and `dialogExpiry` settings: cross-session messages sent to a session running with bypassed permissions are held for your approval, and messages to other sessions auto-deliver
- Added `subkind: 'peer-send-message'` to the `task-notification` member of `SDKMessageOrigin`, marking a notification raised by a cross-session `SendMessage`
- Added `source: 'archive'` plugin config variant to `Settings`, with `url` and optional `sha256`, for installing plugins from a zip over HTTPS
- Added sandbox credential-masking fields to `Settings`: `decode: 'jwt'` with `maskClaims`, `extract`/`onExtractNoMatch` on `envVars`, and `awsPairs`/`sigv4` for AWS SigV4 re-signing
- Fixed long (>200 char) project paths resolving to another project's session directory under a shared sanitized prefix; session list/get/rename/tag/fork/delete and `/resume` no longer cross projects

## 0.3.223

- Added `resumeDropsTurn` option: with `resumeSessionAt`, declares the turn a truncating resume intends to drop; the CLI refuses the resume if anything else would be discarded
- Result messages for repeated 529 overload failures now include `api_error_status: 529`, so SDK consumers can detect overload terminations structurally instead of matching message text
- Bare headless sessions (`-p`, or SDK `query()` without `canUseTool`) now emit `system/permission_denied` stream events when a tool call is auto-denied
- Documented `usage` vs `modelUsage` on stream-json results: `usage` is main-loop-only and per-turn; `modelUsage` is cumulative, covers all query-pipeline calls, and is the field for cost accounting
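
Because `modelUsage` is cumulative, adding it up across results would double-count. A minimal sketch that reads only the latest result, assuming `modelUsage` is keyed by model and each entry has `costUSD`; `ResultFrame` and `sessionCostUsd` are hypothetical names.

```typescript
// Hypothetical subset of a result message, assumed keyed by model name.
interface ResultFrame {
  modelUsage: Record<string, { costUSD: number }>;
}

// Hypothetical helper: sums per-model cost from the most recent result only.
function sessionCostUsd(results: ResultFrame[]): number {
  const latest = results[results.length - 1];
  if (!latest) return 0; // no results yet
  return Object.values(latest.modelUsage).reduce((sum, m) => sum + m.costUSD, 0);
}
```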

## 0.3.222

- Fixed `query({ sessionStore, resume })` not carrying user `settings.json` (`apiKeyHelper`, `env`, `hooks`, `permissions`) into the resumed subprocess

## 0.3.221

- Improved `skills` option validation: malformed names (delimiters or control characters) and wildcard-form names are rejected with a clear error; use `skills: 'all'` to enable every skill
- Fixed external MCP servers passed via the `mcpServers` option not being connected before the first turn, which caused the model to emit tool calls as literal text

## 0.3.220

- Updated to parity with Claude Code v2.1.220

## 0.3.219

- Added opt-in `cancel_queued` to the interrupt control request (capability `interrupt_cancel_queued_v1`): cancels queued and pending-dispatch messages alongside the abort
- Added `fast_mode_disabled_reason` to result and init messages so SDK hosts can explain why fast mode is off
- Added `DirectoryAdded` lifecycle hook event to the control protocol, fired when a new working directory is registered mid-session
- Fixed the initialize response reporting `fast_mode_state` from the spawn-time model after a model switch
- Added `sandbox.network.strictAllowlist` to SDK settings types for deterministically denying non-allowlisted hosts in sandboxed commands
- Added `workflowSizeGuideline` to SDK settings types for setting the advisory dynamic-workflow size guideline

## 0.3.218

- `SkillToolOutput` now reports `background: true` when a forked skill was dispatched as a detached background agent
- Fixed the result event's `api_error_status` reporting `null` for rate-limit and overloaded errors delivered mid-stream; it now reports `429`/`529`
- Added `canonicalModel` and `provider` to each `modelUsage` entry in result messages so downstream billing can look up the correct rate table for `costUSD`
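
A sketch of branching on `api_error_status` instead of matching message text. The `classifyApiError` helper and its labels are hypothetical.

```typescript
// Hypothetical helper with illustrative labels.
function classifyApiError(
  apiErrorStatus: number | null | undefined,
): "rate-limited" | "overloaded" | "other" | "none" {
  if (apiErrorStatus == null) return "none"; // null or missing
  if (apiErrorStatus === 429) return "rate-limited";
  if (apiErrorStatus === 529) return "overloaded";
  return "other";
}
```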

## 0.3.217

- Changed subagents to no longer spawn nested subagents by default (depth cap lowered from 5 to 1); set `CLAUDE_CODE_MAX_SUBAGENT_SPAWN_DEPTH` to allow deeper nesting
- Added a cap on concurrently running subagents (default 20, override with `CLAUDE_CODE_MAX_CONCURRENT_SUBAGENTS`)
- Fixed Remote Control sessions not re-sending pending permission prompts to clients that connect after the prompt appeared
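
A minimal sketch of setting both subagent limits, assuming they are passed to the CLI as environment variables on top of an existing environment. `withSubagentLimits` is a hypothetical helper.

```typescript
type EnvVars = Record<string, string | undefined>;

// Hypothetical helper: copies the base environment and sets both limits as strings.
function withSubagentLimits(base: EnvVars, maxDepth: number, maxConcurrent: number): EnvVars {
  return {
    ...base,
    CLAUDE_CODE_MAX_SUBAGENT_SPAWN_DEPTH: String(maxDepth),
    CLAUDE_CODE_MAX_CONCURRENT_SUBAGENTS: String(maxConcurrent),
  };
}
```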

## 0.3.216

- Added optional `skippedLinks` count to `rewindFiles` responses for paths the rewind safety guards refused to restore or delete
- Added `tool_result_meta` sidecar to user messages (`non_execution_kind`, `user_feedback`) so consumers can classify denied, interrupted, or cancelled tool calls without string-matching result prose
- Added optional `user_message_uuid` and `request_sent_wall_ms` fields to the success result message for cross-host request-latency correlation

## 0.3.215

- Updated to parity with Claude Code v2.1.215

## 0.3.214

- `set_permission_mode` now rejects unrecognized permission modes with an error instead of silently adopting them; the `'manual'` alias is accepted at every ingress
- Added optional `subkind: 'scheduled-trigger'` to the `task-notification` member of `SDKMessageOrigin`, marking deliveries that are the fired prompt of a user-configured scheduled task
- `applyFlagSettings({effortLevel})` now accepts `'max'` in its TypeScript type (runtime already supported it)
- Assistant messages truncated by `interrupt()` now carry `aborted: true`, so consumers can distinguish a mid-stream partial from a completed message
- Added optional `subagent_type` and `subagent_retry` fields to `tool_progress` messages so clients can show a subagent waiting out an API rate-limit retry
- The `system/init` message's `plugins` entries and the `reload_plugins` response now include each plugin's manifest `version`
- `SessionStart` hooks now report source `"fork"` instead of `"resume"` when the session begins as a fork

## 0.3.213

- Updated to parity with Claude Code v2.1.213

## 0.3.212

- Fixed dash-leading `resumeSessionAt` and `sessionId` values being passed to the CLI as separate argv tokens; both now use equals-form (`--flag=value`)
- Agent tool output now includes the resolved model when a mid-turn model swap changed the subagent's model
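
A sketch of why the equals form matters: a dash-leading value passed as its own argv token can be parsed as a separate flag, while `--flag=value` keeps it bound to its flag. `toEqualsArgv` and the flag name are hypothetical and do not reflect the SDK's internal code.

```typescript
// Hypothetical helper: emits one `--flag=value` token per entry.
function toEqualsArgv(flags: Record<string, string>): string[] {
  return Object.entries(flags).map(([flag, value]) => `--${flag}=${value}`);
}

// Illustrative flag name; the dash-leading value stays inside a single token.
const boundArgv = toEqualsArgv({ "example-flag": "-abc" }); // ["--example-flag=-abc"]
```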

## 0.3.211

- Fixed `--replay-user-messages` with `--include-partial-messages` emitting the turn-start user replay after the first content block instead of before the turn's content events
- Added `SDKAssistantMessage.timestamp` (ISO-8601) to the live stream, matching `SDKUserMessage`; older emitters omit it, so consumers should fall back to receive time
- Added rate-limit message prefix buckets (`USAGE_LIMIT_ERROR_PREFIXES` and siblings) as `@alpha` exports for classifying rate-limit messages without hand-mirrored lists
- Improved process-exit errors to include the CLI's stderr output, so a failed child reports its actual cause instead of only an exit code
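
A minimal sketch of the receive-time fallback for `timestamp`. `messageTimeMs` is a hypothetical helper, and also falling back on an unparseable value is a choice made for this example.

```typescript
// Hypothetical helper: prefers the emitter's ISO-8601 timestamp over receive time.
function messageTimeMs(message: { timestamp?: string }, receivedAtMs: number): number {
  const parsed = message.timestamp ? Date.parse(message.timestamp) : NaN;
  // Missing or unparseable timestamps fall back to when the host received the message.
  return Number.isNaN(parsed) ? receivedAtMs : parsed;
}
```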

## 0.3.210

- Added `timedOutAfterMs` to `BashToolOutput`, set when a command is auto-backgrounded on timeout

## 0.3.209

- Updated to parity with Claude Code v2.1.209

## 0.3.208

- Fixed a caller abort during a pending SDK hook callback being converted into hook success, which let `PreToolUse`-gated tools execute after the abort
- Fixed a per-query resource leak in the SDK's process tracking when spawning the CLI fails (nonexistent or inaccessible executable path)
- Fixed a timed-out SDK `UserPromptSubmit` hook callback killing the entire query with an empty error; it now blocks the prompt with a clear timeout message and the session continues
- Fixed `extraArgs` values that look like flags (e.g. `resume: '--version'`) being parsed as their own CLI flags; dash-leading values are now bound with equals-form argv
- Fixed an abort-listener leak: streaming queries sharing one `AbortController` no longer accumulate `abort` listeners on its signal after each completed query
- Fixed `createSdkMcpServer` docs pointing at a nonexistent env var; the MCP tool-call timeout knob is `MCP_TOOL_TIMEOUT`
- Fixed an uncaught exception when writing to stdin after the Claude Code subprocess has exited

## 0.3.207

- Fixed `canUseTool` returning `{behavior: 'allow'}` without `updatedInput` being rejected as a deny with a raw ZodError message; the tool now runs with the original input per the documented contract
- The Agent tool's structured result now has a published SDK type (`AgentToolCompletedOutput`) that matches the emitted object exactly
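
A sketch that models the `canUseTool` contract described above: an allow without `updatedInput` runs the tool with its original input. `AllowDecision` and `effectiveInput` are hypothetical names, not SDK exports.

```typescript
type ToolInput = Record<string, unknown>;

// Hypothetical subset of an allow decision.
interface AllowDecision {
  behavior: "allow";
  updatedInput?: ToolInput;
}

// Hypothetical model of the behavior: the original input is used unless replaced.
function effectiveInput(original: ToolInput, decision: AllowDecision): ToolInput {
  return decision.updatedInput ?? original;
}
```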

## 0.3.206

- Added `command_lifecycle` frames to stream-json and SDK sessions, reporting each uuid-stamped message's terminal state (`queued`/`started`/`completed`/`cancelled`/`discarded`); zero-API results no longer report stale `duration_api_ms`

## 0.3.205

- Interrupt control responses now include `still_queued` (UUIDs of queued async messages that will still run), `Query.interrupt()` returns the typed receipt, and `system/init` advertises an `interrupt_receipt_v1` capability for feature detection
- Added structured `name` and `body` fields to peer-message session events, exposing the sender display name and decoded message body
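
A sketch of feature detection for the interrupt receipt. It assumes `system/init` lists capabilities in a string array named `capabilities` (that field name is an assumption); `supportsInterruptReceipt` is a hypothetical helper.

```typescript
// Assumption: capabilities arrive as an optional string array on `system/init`.
interface InitFrame {
  capabilities?: string[];
}

// Hypothetical helper: read `still_queued` only when this returns true.
function supportsInterruptReceipt(init: InitFrame): boolean {
  return init.capabilities?.includes("interrupt_receipt_v1") ?? false;
}
```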

## 0.3.204

- Added `terminal_reason` values `tool_deferred_unavailable` (a deferred tool resume found the tool gone; previously an `is_error` result with no reason, which lifecycle sweeps read as a clean completion) and `turn_setup_failed` (the turn-input builder threw before the turn started). Both classify as dead turns, so commands consumed by them report `command_lifecycle` state `cancelled`
- Fixed the post-merge cancel backstop cancelling every member of a coalesced prompt batch when a cancel named only one: uncancelled siblings now re-merge and run (previously they were reported `cancelled`, which on remote transports acknowledged them as processed and silently dropped messages nobody cancelled)
- Added `terminal_reason` values `api_error`, `malformed_tool_use_exhausted`, `budget_exhausted`, and `structured_output_retry_exhausted`. Turns that give up after exhausting API retries or on malformed tool use previously reported `completed`; budget and structured-output exhaustion results previously omitted `terminal_reason`. Commands consumed by such turns now report `command_lifecycle` state `cancelled` instead of `completed` (preferring a duplicate delivery over a lost message)
- Updated to parity with Claude Code v2.1.204
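
A minimal sketch of flagging the `terminal_reason` values added in this release whose commands report `cancelled`. The set covers only the values named above and may not be exhaustive; `isDeadTurn` is a hypothetical helper.

```typescript
// Only the reasons introduced in 0.3.204; assumed not to be the full list.
const DEAD_TURN_REASONS = new Set([
  "tool_deferred_unavailable",
  "turn_setup_failed",
  "api_error",
  "malformed_tool_use_exhausted",
  "budget_exhausted",
  "structured_output_retry_exhausted",
]);

// Hypothetical helper: true when the reason is one of the values above.
function isDeadTurn(terminalReason: string | undefined): boolean {
  return terminalReason !== undefined && DEAD_TURN_REASONS.has(terminalReason);
}
```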

## 0.3.203

- Added a `background_tasks_changed` system message with the full set of live background tasks on every membership change, so consumers can track background activity as a level instead of pairing `task_started`/`task_notification` edges
- Fixed stable releases shipping a `sdk.d.ts` with unresolved type references that broke consumer typechecking with `skipLibCheck` disabled
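
A sketch of level-style tracking: each `background_tasks_changed` message replaces the known set, so a missed start or stop edge is corrected by the next snapshot. The `BackgroundTaskTracker` class is hypothetical.

```typescript
// Hypothetical tracker that treats every message as a full snapshot.
class BackgroundTaskTracker {
  private live: unknown[] = [];

  // Pass the live background tasks listed in the message.
  apply(liveTasks: readonly unknown[]): void {
    // Replace rather than patch, so no start/stop pairing is needed.
    this.live = [...liveTasks];
  }

  get busy(): boolean {
    return this.live.length > 0;
  }
}
```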

## 0.3.202

- Added `parent_agent_id` field to subagent session messages for building depth-2+ agent trees from disk-persisted metadata
- Fixed `apply_flag_settings` with a non-object settings value crashing the session instead of returning a control error

## 0.3.201

- Updated to parity with Claude Code v2.1.201

## 0.3.200

- Added `'manual'` as an accepted alias for the `'default'` permission mode in SDK inputs
- Fixed `onSetPermissionMode` callback not firing for SDK-hosted Remote Control sessions
- Fixed the `set_model` control request accepting unrecognized model strings; invalid models are now rejected before they take effect

## 0.3.199

- Added `requestId` to `canUseTool` callback options for correlating out-of-band permission responses, and support for returning `null` to suppress the SDK's automatic control response
- Added `blocked` field to `workflow_agent` progress events indicating when an agent was blocked by the auto-mode safety classifier
- Added `mode: "mask"` and per-credential `injectHosts` to `sandbox.credentials` settings types for injecting masked credentials into sandboxed commands

## 0.3.198

- Added a runtime warning when `canUseTool` is configured alongside `allowedTools` or `bypassPermissions`, which shadow the callback
- Added a per-server `request_timeout_ms` option to the `mcp_set_servers` control request
- Fixed `SDKUserMessage.isSynthetic` not being mapped to `isMeta` on ingestion, which could cause synthetic messages to be treated as real user messages
- Fixed workflow progress events silently dropping the earliest agents from the list while the phase counter remained correct

## 0.3.197

- Updated to parity with Claude Code v2.1.197

## 0.3.196

- Added `prompt_id` field to hook input payloads for correlating hook events with OpenTelemetry prompt-level events
- Fixed control protocol deduplication dropping tool-use IDs after 1000 resolutions, which could cause duplicate `tool_result` deliveries in long-running sessions

## 0.3.195

- Added `Query.reinitialize()` to re-send the initialize control request and redeliver pending permission/dialog prompts after a transport gap
- Fixed `commands_changed` event not being emitted for synced skills when the skill list resolves before the change-detector subscribes

## 0.3.194

- Updated to parity with Claude Code v2.1.194

## 0.3.193

- Added `promptSuggestions` option to Browser SDK `query()` to opt the remote CLI into emitting follow-up suggestions
- Fixed brief console window flashes on Windows when spawning CLI subprocesses

## 0.3.192

- Updated to parity with Claude Code v2.1.192

## 0.3.191

- Added `old_source` field to `NotebookEdit` tool results for `replace` and `delete` operations, enabling inline diffs
- Added `seven_day_overage_included` to `SDKRateLimitInfo.rateLimitType` for per-model weekly usage limits
- Added a `model_scoped` array to the usage response, listing per-model weekly limit windows with utilization and reset times
- Fixed fast mode reverting to standard after the first turn when `settingSources` includes user/project settings

## 0.3.190

- Updated to parity with Claude Code v2.1.190

## 0.3.188

- Updated to parity with Claude Code v2.1.188

## 0.3.187

- Added `sandbox.credentials` to SDK settings types for configuring credential file and environment variable denial in sandboxed commands

## 0.3.186

- Added `agent_id` field to `can_use_tool` control requests — background agents now forward permission prompts to `canUseTool` instead of auto-denying, and stdin stays open while background tasks are running
- Added `ReadMcpResourceDirTool` tool type to SDK schemas — MCP resource directory listing is now a dedicated tool instead of a fallback inside `ReadMcpResourceTool`
- Added `rewind_conversation` control request for rewinding a conversation to a previous point with durable resume anchor support

## 0.3.185

- Updated to parity with Claude Code v2.1.185

## 0.3.184

- Updated to parity with Claude Code v2.1.184

## 0.3.183

- Updated to parity with Claude Code v2.1.183

## 0.3.182

- Updated to parity with Claude Code v2.1.182

## 0.3.181

- Added `errorCode`, `canUserPurchaseCredits`, and `hasChargeableSavedPaymentMethod` fields to `SDKRateLimitInfo` for detecting credits-required rate limits
- Added `tool_use_meta.icon_url` to assistant messages, populated from MCP server directory metadata
- Fixed SDK-hosted Remote Control sessions dropping `file_attachments` from inbound user messages

## 0.3.180

- Updated to parity with Claude Code v2.1.180

## 0.3.179

- Added optional `tool_use_meta` sidecar to assistant messages with display-friendly names for tool calls, so SDK consumers can render human-readable labels instead of raw wire names
- Fixed `-p` mode exiting before a completed background agent's notification was delivered, causing interim text to ship as the final result
- Fixed remote (stream-json) sessions appearing busy for the entire duration of a background workflow — the turn result is now emitted at the turn boundary and the session reports idle while background tasks continue

## 0.3.178

- Spawn failures on an existing native binary now explain the likely libc mismatch (musl binary on a glibc host) and suggest `options.pathToClaudeCodeExecutable`
- Permission-denied advisory messages now carry typed denial reasons (`safetyCheck`, `asyncAgent`), enabling SDK consumers to programmatically match denial causes
- Fixed `UserPromptSubmit` hook block feedback not being emitted to the SDK event stream; consumers now see why a hook blocked a prompt instead of hitting a silent hang
- Remote Control workers now send a `worker_shutting_down` system message on graceful exit so remote clients can show why the session ended
- Fixed MCP server-level specs (`mcp__server`, `mcp__server__*`) in `disallowedTools` being silently ignored — they now correctly remove all tools from the named server
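
One way to picture the server-level matching for `disallowedTools`, as a sketch rather than the SDK's matcher. It assumes MCP tools are named `mcp__<server>__<tool>` and that server names contain no `__`; `isDisallowed` and the `github` server name are hypothetical.

```typescript
// Hypothetical helper; assumes tool names of the form mcp__<server>__<tool>.
function isDisallowed(toolName: string, disallowedTools: string[]): boolean {
  return disallowedTools.some((spec) => {
    if (spec === toolName) return true; // Exact tool match.

    // Accept both `mcp__server` and `mcp__server__*`.
    const match = /^mcp__(.+?)(?:__\*)?$/.exec(spec);
    // A remaining `__` means the spec names a single tool, not a whole server.
    if (!match || match[1].includes("__")) return false;

    // The trailing `__` stops `mcp__git` from matching `mcp__github__...`.
    return toolName.startsWith(`mcp__${match[1]}__`);
  });
}

const blocked = isDisallowed("mcp__github__create_issue", ["mcp__github"]); // true
```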

## 0.3.177

- Updated to parity with Claude Code v2.1.177

## 0.3.176

- Fixed turn `result` messages being dropped when multiple turns complete while a background agent or workflow is running
- Fixed background agent, remote agent, and MCP task state not being restored when resuming a session via the SDK

## 0.3.175

- Updated to parity with Claude Code v2.1.175

## 0.3.174

- SDK consumers now receive the `system/model_fallback` message for all fallback triggers: `overloaded`, `server_error`, and `last_resort`, in addition to `model_not_found` and `permission_denied`. The message's `trigger` field gained the `server_error` and `last_resort` values

## 0.3.173

- Updated to parity with Claude Code v2.1.173

## 0.3.172

- SDK `plugins` option now accepts `skipMcpDiscovery: true` per plugin, so a host that manages a plugin's MCP connections itself can load skills/hooks from the plugin path without the engine re-reading its `.mcp.json`
- Fixed slash-followed-by-whitespace input (e.g. `/ add tests`) being silently dropped instead of treated as a plain prompt
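
A small sketch of the slash distinction, assuming a slash command is a `/` followed immediately by a non-whitespace character. `classifyInput` is hypothetical and may not match the CLI's actual parser.

```typescript
// Hypothetical helper; assumption: commands have no whitespace right after the slash.
function classifyInput(text: string): "command" | "prompt" {
  return /^\/\S/.test(text) ? "command" : "prompt";
}

const kind = classifyInput("/ add tests"); // "prompt"
```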

## 0.3.171

- Updated to parity with Claude Code v2.1.171

## 0.3.170

- Added the `claude-fable-5` model and the `fable` alias to SDK model types. https://www.anthropic.com/news/claude-fable-5-mythos-5
- Updated to parity with Claude Code v2.1.170

## 0.3.169

- Added an experimental `usage_EXPERIMENTAL_MAY_CHANGE_DO_NOT_RELY_ON_THIS_API_YET()` method on `Query` that returns structured session cost, plan rate-limit, and local usage-behavior data
- Added an `sse` option (`SSEOptions`) to `BrowserQueryOptions` as an alternative to `websocket`, for browser SDK consumers who prefer Server-Sent Events

## 0.3.168

- Updated to parity with Claude Code v2.1.168

## 0.3.167

- Updated to parity with Claude Code v2.1.167

## 0.3.166

- Fixed MCP resource tools not being injected for servers added at runtime via the `mcp_set_servers` control request

## 0.3.165

- Updated to parity with Claude Code v2.1.165

## 0.3.164

- Updated to parity with Claude Code v2.1.164

## 0.3.163

- `stop_task` control requests now return success when the target task is already gone (`not_found` or `not_running`), so SDK clients can reliably prune stale task chips
- Fixed SDK hosts being unable to add built-in MCP servers (e.g. `claude-in-chrome`) via `setMcpServers` when the CLI was launched without them
- `Stop` and `SubagentStop` hook events now support `additionalContext` in `hookSpecificOutput`, enabling non-error feedback that continues the turn

## 0.3.162

- Refusal error messages now carry `stop_reason: "refusal"` and `stop_details` on the assistant message and in session transcripts, so SDK consumers can detect refusals without text-matching the error content
- Agent SDK sessions on native builds now default to fast embedded `find`/`grep` search in Bash, matching the interactive CLI, instead of always registering the dedicated Grep/Glob tools. To keep the dedicated tools (e.g. to intercept searches via `canUseTool` or hooks), name them in the `tools` option or reference them in `allowedTools`
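
A minimal sketch of detecting a refusal from `stop_reason` rather than from the error text. The two field names come from this release; nesting them under `message`, the `MessageLike` type, and `findRefusal` are assumptions, and `stop_details` is left as `unknown` because its shape is not given here.

```typescript
// Hypothetical shape; assumption: the stop fields live under `message`.
interface MessageLike {
  type: string;
  message?: { stop_reason?: string | null; stop_details?: unknown };
}

// Hypothetical helper: returns the first refused assistant message, if any.
function findRefusal(messages: MessageLike[]): MessageLike | undefined {
  return messages.find(
    (m) => m.type === "assistant" && m.message?.stop_reason === "refusal",
  );
}
```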

## 0.3.161

- The `initialize` control request is now idempotent: a second `initialize` returns the same success payload instead of an `Already initialized` error. `ControlResponse` gains an optional `pending_permission_requests` field, mirroring `ControlErrorResponse`
- `applyFlagSettings` now live-applies `agent` changes: switching the active agent (or passing `null` to reset) takes effect on the next turn in a running session

## 0.3.160

- Fixed SDK hook callbacks swallowing abort signals: aborting during a `PostToolUse` hook now ends the turn with a final `result` message instead of hanging the calling process

## 0.3.159

- Updated to parity with Claude Code v2.1.159

## 0.3.158

- Updated to parity with Claude Code v2.1.158

## 0.3.157

- Updated to parity with Claude Code v2.1.157

## 0.3.156

- Updated to parity with Claude Code v2.1.156

## 0.3.155

- Updated to parity with Claude Code v2.1.155

## 0.3.154

- Fixed stdio MCP servers being incorrectly restarted on every reconcile pass due to config-equality false positives

## 0.3.153

- Updated to parity with Claude Code v2.1.153

## 0.3.152

- `SessionStart` hooks can now return `reloadSkills: true` to trigger a skill re-scan, and set the session title via `hookSpecificOutput.sessionTitle`
- Added a `MessageDisplay` hook event that lets hooks transform or hide assistant message text as it is displayed

## 0.3.151

- Updated to parity with Claude Code v2.1.151

## 0.3.150

- The `api_retry` system message now reports `error: 'overloaded'` for 529 responses, instead of `'rate_limit'` (which is now reserved for 429). Consumers that handled 529 via `error === 'rate_limit'` should also match `'overloaded'`, or switch to `error_status === 529`.
- Updated to parity with Claude Code v2.1.150
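
A sketch of an `api_retry` check that should work on both sides of this change, assuming older versions also set `error_status` to 529 on these messages. The `ApiRetryLike` type and both helpers are hypothetical.

```typescript
// Hypothetical subset of an `api_retry` system message.
interface ApiRetryLike {
  error: string;
  error_status: number | null;
}

// 529: reported as 'overloaded' now, and as 'rate_limit' with status 529 before.
function isOverloaded(msg: ApiRetryLike): boolean {
  return msg.error === "overloaded" || msg.error_status === 529;
}

// Excludes the old-style 529 messages that were labeled 'rate_limit'.
function isRateLimited(msg: ApiRetryLike): boolean {
  return msg.error === "rate_limit" && msg.error_status !== 529;
}
```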

## 0.3.149

- Fixed `options.env` dropping `CLAUDE_AGENT_SDK_VERSION` (used for `User-Agent` and telemetry) when a custom environment is supplied, and corrected the `Options.env` docs to state that the value replaces the subprocess environment rather than merging with `process.env`

## 0.3.148

- Updated to parity with Claude Code v2.1.148

## 0.3.147

- Updated to parity with Claude Code v2.1.147

## 0.3.146

- Updated to parity with Claude Code v2.1.146

## 0.3.145

- Updated to parity with Claude Code v2.1.145

## 0.3.144

- Assistant messages and `StopFailure` hooks now report `error: 'model_not_found'` when the selected model doesn't exist or isn't available, instead of the generic `'invalid_request'`. The `api_error_status` field on result messages is now documented.
- Added `@anthropic-ai/claude-agent-sdk/extract` export for `bun build --compile` consumers: import the platform native binary with `with { type: 'file' }`, call `extractFromBunfs(binPath)` to copy it out of the compiled executable's virtual filesystem, and pass the result to `options.pathToClaudeCodeExecutable`

## 0.3.143

- `@anthropic-ai/sdk` and `@modelcontextprotocol/sdk` are now `peerDependencies` instead of `dependencies`. Runtime is unaffected (both are bundled); npm, bun, and pnpm auto-install them. Yarn Classic users should add them explicitly for full TypeScript type resolution

## 0.3.142

- **Breaking:** Removed the v2 session API (`unstable_v2_createSession`, `unstable_v2_resumeSession`, `unstable_v2_prompt`, `SDKSession`, `SDKSessionOptions`), deprecated since 0.2.133. Use `query()` — pass an `AsyncIterable<SDKUserMessage>` for multi-turn, or `options.resume` to continue a session.
- **Breaking:** MCP servers now connect in the background by default; sessions start immediately and slow servers report `status: "pending"` in `init` until ready. Set `MCP_CONNECTION_NONBLOCKING=0` to restore the old behavior of waiting up to 5s before the first query, or mark a server `alwaysLoad: true` to require it in turn 1.
- **Breaking:** Headless and SDK sessions now use Task tools (`TaskCreate` / `TaskUpdate` / `TaskGet` / `TaskList`) instead of `TodoWrite`, which has been deprecated since 0.2.136. Tool consumers should accumulate state by task ID instead of replacing a snapshot list.
- Surfaced `request_id`, `subagent_type`, and `task_description` on SDK message types and task system events
- Headless `--sdk-url` sessions now exit non-zero with a stderr diagnostic when the remote transport closes permanently (401/403/404 or a permanent WebSocket close), instead of silently exiting 0
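
A minimal sketch of accumulating by task ID after the `TodoWrite` migration. The `TaskEvent` shape (`id`, `subject`, `status`), the status values, and `applyTaskEvent` are hypothetical; a real consumer would derive them from the Task tools' inputs and outputs.

```typescript
// Hypothetical, normalized view of Task tool calls.
type TaskStatus = "pending" | "in_progress" | "completed";
type TaskEvent =
  | { tool: "TaskCreate"; id: string; subject: string }
  | { tool: "TaskUpdate"; id: string; status: TaskStatus };

interface Task {
  subject: string;
  status: TaskStatus;
}

// Each event touches one entry; the other tasks are left as they were.
function applyTaskEvent(tasks: Map<string, Task>, event: TaskEvent): void {
  if (event.tool === "TaskCreate") {
    tasks.set(event.id, { subject: event.subject, status: "pending" });
    return;
  }
  const existing = tasks.get(event.id);
  // Assumption: updates for unknown IDs are ignored.
  if (existing) tasks.set(event.id, { ...existing, status: event.status });
}

const tasks = new Map<string, Task>();
applyTaskEvent(tasks, { tool: "TaskCreate", id: "1", subject: "Write tests" });
applyTaskEvent(tasks, { tool: "TaskCreate", id: "2", subject: "Fix lint" });
applyTaskEvent(tasks, { tool: "TaskUpdate", id: "1", status: "completed" });
```

Replacing the whole list on each call, as a snapshot consumer would, loses task `2` on the final update.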

## 0.2.141

- `TaskCreateInput`, `TaskCreateOutput`, `TaskGetInput`, `TaskGetOutput`, `TaskUpdateInput`, `TaskUpdateOutput`, `TaskListInput`, and `TaskListOutput` types are now exported from `@anthropic-ai/claude-agent-sdk/sdk-tools` and included in the `ToolInputSchemas`/`ToolOutputSchemas` unions
- Aligned the `@anthropic-ai/sdk` dependency to `^0.93.0`

## 0.2.140

- Updated to parity with Claude Code v2.1.140

## 0.2.139

- Updated to parity with Claude Code v2.1.139

## 0.2.138

- Updated to parity with Claude Code v2.1.138

## 0.2.137

- Updated to parity with Claude Code v2.1.137

## 0.2.136

- Added `resolveSettings()` (alpha) to inspect effective merged settings without spawning the Claude CLI; reads MDM (plist/HKLM/HKCU) for parity with CLI startup
- Deprecated `TodoWrite` tool — future versions will switch to Task tools (`TaskCreate`, `TaskGet`, `TaskUpdate`, `TaskList`)

## 0.2.135

- Updated to parity with Claude Code v2.1.135

## 0.2.134

- Updated to parity with Claude Code v2.1.134

## 0.2.133

- Deprecated the unstable v2 session API (`unstable_v2_createSession` / `unstable_v2_resumeSession` / `unstable_v2_prompt`); use `query()` instead
- Deprecated passing `'Skill'` in `allowedTools` — use the `skills` option instead
- Updated to parity with Claude Code v2.1.133

## 0.2.132

- Documented `applyFlagSettings()` in the TypeScript Agent SDK reference and added support for `null` on top-level keys to clear flag-settings overrides
- Updated to parity with Claude Code v2.1.132

## 0.2.131

- Updated to parity with Claude Code v2.1.131

## 0.2.130

- Updated to parity with Claude Code v2.1.130

## 0.2.129

- Updated to parity with Claude Code v2.1.129

## 0.2.128

- Updated to parity with Claude Code v2.1.128

## 0.2.127

- Updated to parity with Claude Code v2.1.127

## 0.2.126

- Added `origin` to result messages (`SDKResultSuccess` / `SDKResultError`); it forwards the triggering message's `SDKMessageOrigin` so consumers can distinguish user-prompted results from `task-notification` follow-ups
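
A short sketch of filtering results by `origin`. The `kind` discriminator on the origin object, the `ResultLike` type, and `userPromptedResults` are assumptions; check `SDKMessageOrigin` for the actual shape.

```typescript
// Hypothetical shape; assumption: the origin is discriminated by `kind`.
interface ResultLike {
  result: string;
  origin?: { kind: string };
}

// Hypothetical helper: drops results triggered by task notifications.
function userPromptedResults(results: ResultLike[]): ResultLike[] {
  return results.filter((r) => r.origin?.kind !== "task-notification");
}
```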

## 0.2.125

- Updated to parity with Claude Code v2.1.125

## 0.2.124

- Updated to parity with Claude Code v2.1.124

## 0.2.123

- Updated to parity with Claude Code v2.1.123

## 0.2.122

- Updated to parity with Claude Code v2.1.122

## 0.2.121

- Added `updatedToolOutput` to `PostToolUseHookSpecificOutput` for replacing tool output on all tools. `updatedMCPToolOutput` is deprecated.

## 0.2.120

- Added `skills` option (`string[] | 'all'`) to control which Skills are loaded into the main session, matching the Python SDK

## 0.2.119

- Added `forwardSubagentText` option to stream subagent text deltas to SDK consumers
- `excludeDynamicSections` now keeps static auto-memory instructions in the cacheable system-prompt block; only the per-user memory directory path and per-machine environment values are relocated to the first user message
- Long-running SDK sessions now reconnect claude.ai-proxied MCP servers after a transport-stream abort
- `SessionStore.append()` failures are now retried up to 3 times with short backoff before the batch is dropped and `mirror_error` is emitted

## 0.2.118

- Added `Options.managedSettings` so embedders can pass policy-tier settings to the spawned CLI in memory; IT-controlled managed sources take precedence over them

## 0.2.117

- Updated to parity with Claude Code v2.1.117

## 0.2.116

- Updated to parity with Claude Code v2.1.116

## 0.2.115

- Updated to parity with Claude Code v2.1.115

## 0.2.114

- Updated to parity with Claude Code v2.1.114

## 0.2.113

- Changed the SDK to spawn a native Claude Code binary (via a per-platform optional dependency) instead of bundled JavaScript
- Added `sessionStore` option (alpha) to `query()` and session helpers for mirroring session transcripts to external storage, along with `SessionStore`/`SessionKey`/`SessionStoreEntry` types, an `InMemorySessionStore` reference implementation, and `importSessionToStore()` for migrating existing sessions
- Added `deleteSession()` for removing a session from disk or a `SessionStore`
- Added `SDKMirrorErrorMessage` (`subtype: 'mirror_error'`) to the `SDKMessage` union — emitted when a `sessionStore.append()` batch fails
- **Breaking:** `options.env` once again replaces `process.env` for the CLI subprocess instead of overlaying it. To add or override individual variables, pass `env: { ...process.env, MY_VAR: "x" }`
- Added `title` option to `query()` — sets the session title and skips auto-generation
- Added OpenTelemetry trace context propagation — the caller's active trace context is forwarded to the CLI subprocess so spans parent under your distributed trace
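
A minimal model of the `options.env` replace semantics, showing why the spread matters. `subprocessEnv` and `parentEnv` (standing in for `process.env`) are hypothetical, and any variables the SDK adds on its own are ignored.

```typescript
type Env = Record<string, string | undefined>;

// Hypothetical model: a supplied env fully replaces the inherited one.
function subprocessEnv(inherited: Env, optionsEnv?: Env): Env {
  return optionsEnv ?? inherited;
}

// Hypothetical stand-in for process.env.
const parentEnv: Env = { PATH: "/usr/bin", HOME: "/home/dev" };

// PATH and HOME are lost: only MY_VAR reaches the subprocess.
const replaced = subprocessEnv(parentEnv, { MY_VAR: "x" });

// Spreading first keeps the inherited variables and adds MY_VAR.
const extended = subprocessEnv(parentEnv, { ...parentEnv, MY_VAR: "x" });
```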

## 0.2.112

- Updated to parity with Claude Code v2.1.112

## 0.2.111

- Opus 4.7 is now available! This version of the SDK is required to use it.
- `mcp_set_servers` control request: remote (http/sse) server entries can now carry per-tool `permission_policy` values, which are applied to the session's allow/deny rules
- `startup()` and `WarmQuery` are now part of the public TypeScript API
- Changed `options.env` to overlay the inherited `process.env` instead of replacing it

## 0.2.110

- Fixed `unstable_v2_createSession` not respecting `cwd`, `settingSources`, and `allowDangerouslySkipPermissions` options
- Added optional `shouldQuery` field to `SDKUserMessage`; set it to `false` to append a user message without triggering an assistant turn
- Fixed `shouldQuery: false` messages incorrectly triggering auto-title generation, prompt suggestions, and `UserPromptSubmit` hooks
- Auto session-title generation now respects `CLAUDE_CODE_DISABLE_NONESSENTIAL_TRAFFIC` and `CLAUDE_CODE_DISABLE_TERMINAL_TITLE`
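
A sketch of a message stream that adds context with `shouldQuery: false` before asking a question. `UserMessageLike` is a simplified stand-in for `SDKUserMessage`, and `prompts`, `triggersTurn`, and the message text are hypothetical.

```typescript
// Simplified stand-in; the real SDKUserMessage may require more fields.
interface UserMessageLike {
  type: "user";
  message: { role: "user"; content: string };
  shouldQuery?: boolean;
}

// Hypothetical input stream: one context-only message, then one real prompt.
async function* prompts(): AsyncGenerator<UserMessageLike> {
  yield {
    type: "user",
    message: { role: "user", content: "Context: the build failed on CI." },
    shouldQuery: false, // Appended without starting an assistant turn.
  };
  yield {
    type: "user",
    message: { role: "user", content: "What should I check first?" },
  };
}

// Assumption: omitting the optional field triggers a turn as usual.
function triggersTurn(msg: UserMessageLike): boolean {
  return msg.shouldQuery !== false;
}
```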

## 0.2.109

- Updated to parity with Claude Code v2.1.109

## 0.2.108

- `SDKStatus` now includes `'requesting'`; when `includePartialMessages` is enabled, a `{ type: 'system', subtype: 'status', status: 'requesting' }` message is emitted in the stream before each API request

## 0.2.107

- Updated to parity with Claude Code v2.1.107

## 0.2.106

- Updated to parity with Claude Code v2.1.106

## 0.2.105

- Added `system/memory_recall` event and `memory_paths` on `system/init` for SDK renderers to surface memory operations
- Fixed `error_max_structured_output_retries` being emitted when the final retry attempt succeeded, discarding valid structured output

## 0.2.102

- Updated to parity with Claude Code v2.1.102

## 0.2.101

- Security: bumped `@anthropic-ai/sdk` to `^0.81.0` and `@modelcontextprotocol/sdk` to `^1.29.0` to resolve GHSA-5474-4w2j-mq4c and transitive hono advisories
- Fixed resume-session temp directory leaking on Windows when subprocess file handles weren't released before cleanup, and on macOS/APFS when `await using` disposal raced its own cleanup callback
- Fixed `MaxListenersExceededWarning` when running 11+ concurrent `query()` calls

## 0.2.100

- Updated to parity with Claude Code v2.1.100

## 0.2.99

- Updated to parity with Claude Code v2.1.99

## 0.2.98

- Updated to parity with Claude Code v2.1.98

## 0.2.97

- Updated to parity with Claude Code v2.1.97

## 0.2.96

- Updated to parity with Claude Code v2.1.96

## 0.2.95

- Updated to parity with Claude Code v2.1.95

## 0.2.94

- Fixed `getContextUsage()` omitting agents passed via `options.agents` from the `agents` breakdown
- Fixed CJK and other multibyte text being corrupted with U+FFFD in stream-json input/output when chunk boundaries split a UTF-8 sequence
- Fixed MCP server child processes not being cleaned up when an SDK `query()` session ends
- Fixed a failed error-report write crashing the SDK process with `unhandledRejection`
- Updated to parity with Claude Code v2.1.94
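
The U+FFFD corruption can be reproduced with the standard `TextDecoder`. This sketch shows the general failure mode and one common remedy (streaming decode); it is not necessarily how the SDK fixed it, and both helper names are hypothetical.

```typescript
// Two CJK characters, 3 bytes each in UTF-8.
const bytes = new TextEncoder().encode("日本");
// Splitting at byte 4 cuts the second character apart.
const chunks = [bytes.subarray(0, 4), bytes.subarray(4)];

// Decodes each chunk on its own, so partial sequences become U+FFFD.
function decodePerChunk(parts: Uint8Array[]): string {
  return parts.map((p) => new TextDecoder().decode(p)).join("");
}

// One decoder with `stream: true` buffers incomplete sequences across chunks.
function decodeStreaming(parts: Uint8Array[]): string {
  const decoder = new TextDecoder();
  let out = "";
  for (const p of parts) out += decoder.decode(p, { stream: true });
  return out + decoder.decode(); // Flush any remaining bytes.
}
```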

## 0.2.93

- Updated to parity with Claude Code v2.1.93

## 0.2.92

- Updated to parity with Claude Code v2.1.92

## 0.2.91

- Added optional `terminal_reason` field to result messages, exposing why the query loop terminated (`completed`, `aborted_tools`, `max_turns`, `blocking_limit`, etc.)
- Added `'auto'` to the public `PermissionMode` type
- Changed `sandbox` option to default `failIfUnavailable` to `true` when `enabled: true` is passed — `query()` will emit an error result and exit if sandbox dependencies are missing, instead of silently running unsandboxed. Set `failIfUnavailable: false` to allow graceful degradation.
- Updated to parity with Claude Code v2.1.91
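
A small decision-table sketch of the new `failIfUnavailable` default. The option names come from this release; `sandboxOutcome` and its return labels are hypothetical.

```typescript
interface SandboxOptions {
  enabled?: boolean;
  failIfUnavailable?: boolean;
}

// Hypothetical model of what happens at startup.
function sandboxOutcome(
  sandbox: SandboxOptions,
  dependenciesPresent: boolean,
): "sandboxed" | "unsandboxed" | "error" {
  if (!sandbox.enabled) return "unsandboxed";
  if (dependenciesPresent) return "sandboxed";
  // With `enabled: true`, an unset `failIfUnavailable` now counts as true.
  const failIfUnavailable = sandbox.failIfUnavailable ?? true;
  return failIfUnavailable ? "error" : "unsandboxed";
}
```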

## 0.2.90

- Updated to parity with Claude Code v2.1.90

## 0.2.89

- Added `startup()` to pre-warm the CLI subprocess before `query()`, making the first query ~20x faster when startup cost can be paid upfront
- Added `includeSystemMessages` option to `getSessionMessages()` for including system messages in session history
- Added `listSubagents()` and `getSubagentMessages()` functions to retrieve subagent conversation history from sessions
- Added `includeHookEvents` option to enable hook lifecycle messages (`hook_started`, `hook_progress`, `hook_response`) for all hook event types
- Fixed `ERR_STREAM_WRITE_AFTER_END` errors in single-turn queries with SDK MCP servers or hooks when control responses arrive after the result message
- Fixed Zod v4 field `.describe()` metadata being dropped from `createSdkMcpServer` tool schemas
- Fixed `side_question` returning `null` on resume before the first turn completes
- Fixed an empty `settingSources` array causing `--setting-sources ""` to consume the next CLI flag
- Fixed error result messages (`error_during_execution`, `error_max_turns`, `error_max_budget_usd`) so they set `is_error: true` and carry descriptive messages
- Fixed MCP servers getting permanently stuck in a failed state after a connection race — they now retry on the next message

## 0.2.87

- Updated to parity with Claude Code v2.1.87

## 0.2.86

- Added `getContextUsage()` control method to retrieve a breakdown of context window usage by category
- Made `session_id` optional in `SDKUserMessage` type — callers no longer need to provide a session ID when sending user messages, as the SDK assigns one automatically
- Fixed TypeScript types resolving to `any` by adding `@anthropic-ai/sdk` and `@modelcontextprotocol/sdk` as dependencies
- Updated to parity with Claude Code v2.1.86

## 0.2.85

- Added `reloadPlugins()` SDK method to reload plugins and receive refreshed commands, agents, and MCP server status
- Fixed `PreToolUse` hooks with `permissionDecision: "ask"` being ignored in SDK mode
- Updated to parity with Claude Code v2.1.85

## 0.2.84

- Added `taskBudget` option for API-side token budget awareness, allowing the model to pace tool use within a token limit
- Added `enableChannel()` method and `capabilities` field on `McpServerStatus` for SDK-driven MCP channel activation
- Exported `EffortLevel` type (`'low' | 'medium' | 'high' | 'max'`) for consumers to reference effort values directly
- Fixed "[Request interrupted by user]" being shown for errors that were not caused by a user interruption
- Updated to parity with Claude Code v2.1.84

## 0.2.83

- Added `seed_read_state` control subtype to seed `readFileState` with `{path, mtime}` so `Edit` works after the originating `Read` was removed from context
- Changed `session_state_changed` events to opt-in: set `CLAUDE_CODE_EMIT_SESSION_STATE_EVENTS=1` to receive them
- Updated to parity with Claude Code v2.1.83

## 0.2.82

- Updated to parity with Claude Code v2.1.82

## 0.2.81

- Fixed `canUseTool` not providing a working `addRules` suggestion when a write under `.claude/skills/{name}/` hits the bypass-immune safety check
- Updated to parity with Claude Code v2.1.81

## 0.2.80

- Fixed `getSessionMessages()` dropping parallel tool results; sessions with parallel tool calls now return all `tool_use`/`tool_result` pairs
- Updated to parity with Claude Code v2.1.80
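
A sketch of pairing parallel calls with their results by ID rather than by position, assuming each `tool_result` block refers to its call through `tool_use_id` and that content blocks have already been flattened out of the session messages. `Block` is simplified and `pairToolCalls` is hypothetical.

```typescript
// Simplified content blocks, flattened across messages (assumption).
type Block =
  | { type: "tool_use"; id: string; name: string }
  | { type: "tool_result"; tool_use_id: string; content: string };

// Hypothetical helper: `result` stays undefined when no matching result exists.
function pairToolCalls(blocks: Block[]): { name: string; result?: string }[] {
  const results = new Map<string, string>();
  for (const b of blocks) {
    if (b.type === "tool_result") results.set(b.tool_use_id, b.content);
  }
  const pairs: { name: string; result?: string }[] = [];
  for (const b of blocks) {
    if (b.type === "tool_use") pairs.push({ name: b.name, result: results.get(b.id) });
  }
  return pairs;
}
```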

## 0.2.79

- Added `'resume'` to the `ExitReason` type for distinguishing resume-triggered session ends in hooks
- Updated to parity with Claude Code v2.1.79

## 0.2.78

- Updated to parity with Claude Code v2.1.78

## 0.2.77

- Added `api_retry` system messages when retrying transient API errors, exposing attempt count, max retries, delay, and error status
- Updated to parity with Claude Code v2.1.77

## 0.2.76

- Added `forkSession(sessionId, opts?)` for branching conversations from a point
- Added `cancel_async_message` control subtype to drop a queued user message by UUID before execution
- Added `planFilePath` field to `ExitPlanMode` tool input for hooks and SDK consumers
- Added MCP elicitation hook types and `SDKElicitationCompleteMessage` system message for handling MCP server input requests programmatically
- Updated to parity with Claude Code v2.1.76

## 0.2.75

- Added `tag` and `createdAt` fields to `SDKSessionInfo`
- Added `getSessionInfo(sessionId, opts?)` for single-session metadata lookup
- Added `offset` option to `listSessions` for pagination
- Added `tagSession(sessionId, tag, opts?)` for tagging session files
- Added `queued_to_running` status to `AgentToolOutput` — returned when `Agent({resume})` targets a still-running agent
- Improved error messages when the Claude Code subprocess returns an error result — the SDK now surfaces the actual error text instead of a generic "process exited with code 1"
- Updated to parity with Claude Code v2.1.75

## 0.2.74

- Added `renameSession(sessionId, title, opts?)` for renaming session files
- Fixed `import type` from `@anthropic-ai/claude-agent-sdk/sdk-tools` failing under NodeNext/Bundler module resolution (missing exports map entry since v0.2.69)
- Fixed skills with `user-invocable: false` being included in `supportedCommands()` and the `system:init` message's `slash_commands` / `skills` lists
- Updated to parity with Claude Code v2.1.74

## 0.2.73

- Fixed `options.env` being overridden by the `~/.claude/settings.json` env block when not using `user` as a `settingSources` option
- Updated to parity with Claude Code v2.1.73

## 0.2.72

- Added `agentProgressSummaries` option to enable periodic AI-generated progress summaries for running subagents (foreground and background), emitted on `task_progress` events via the new `summary` field
- Added an `applied` section to `getSettings()` with runtime-resolved `model` and `effort` values
- Fixed `toggleMcpServer` and `reconnectMcpServer` failing with "Server not found" for servers passed via `query({mcpServers})`
- Updated to parity with Claude Code v2.1.72

## 0.2.71

- Updated to parity with Claude Code v2.1.71

## 0.2.70

- Fixed `type: "http"` MCP servers failing with HTTP 406 "Not Acceptable" on Streamable HTTP servers that strictly enforce the `Accept: application/json, text/event-stream` header
- Changed `AgentToolInput.subagent_type` to optional — defaults to the `general-purpose` agent when omitted
- Updated to parity with Claude Code v2.1.70

## 0.2.69

- Added `toolConfig.askUserQuestion.previewFormat` option to configure the content format (`'markdown'` or `'html'`) for the `preview` field on `AskUserQuestion` tool options. The `preview` field and `annotations` output are now exposed in the public SDK types.
- Added `supportsFastMode` field to `ModelInfo` indicating whether a model supports fast mode
- Added `agent_id` (for subagents) and `agent_type` (for subagents and `--agent`) fields to hook events
- Fixed SDK-mode MCP servers (registered via `sdkMcpServers` in the `initialize` control request) getting disconnected when background plugin installation refreshes project MCP config
- Reverted an unintentional breaking change from a patch release: `system:init` and `result` events emit `'Task'` as the Agent tool name again instead of `'Agent'`. The wire name will migrate to `'Agent'` in the next minor release.
- Fixed control responses with malformed `updatedPermissions` from SDK hosts blocking tool calls with a `ZodError`; the invalid field is now stripped and a warning is logged instead
- Improved memory usage of `getSessionMessages()` for large sessions with compacted history
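
Since the Agent tool's wire name can be either `'Task'` or `'Agent'` depending on the release, a consumer might accept both. A minimal sketch; `isAgentTool` is hypothetical.

```typescript
// Both wire names mentioned in this release.
const AGENT_TOOL_NAMES = new Set(["Task", "Agent"]);

// Hypothetical helper: exact matching, so names like "TaskCreate" are not caught.
function isAgentTool(toolName: string): boolean {
  return AGENT_TOOL_NAMES.has(toolName);
}
```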

## 0.2.68

- Updated to parity with Claude Code v2.1.68

## 0.2.66

- Updated to parity with Claude Code v2.1.66

## 0.2.63

- Fixed `pathToClaudeCodeExecutable` failing when set to a bare command name (e.g., `"claude"`) that should resolve via `PATH`
- Added `supportedAgents()` method to the `Query` interface to view available subagents
- Fixed MCP replacement tools being incorrectly denied in subagents when using unprefixed MCP tool names

## 0.2.61

- Updated to parity with Claude Code v2.1.61

## 0.2.59

- Added `getSessionMessages()` function for reading a session's conversation history from its transcript file, with support for pagination via `limit` and `offset` options
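
A generic sketch of `limit`/`offset` pagination that could wrap `getSessionMessages()`. `readAllPages` and `fetchPage` are hypothetical, and it assumes a page shorter than `limit` marks the end of the history.

```typescript
// Hypothetical helper: `fetchPage` would forward the options to the SDK call.
async function readAllPages<T>(
  fetchPage: (opts: { limit: number; offset: number }) => Promise<T[]>,
  limit = 100,
): Promise<T[]> {
  const all: T[] = [];
  for (let offset = 0; ; offset += limit) {
    const page = await fetchPage({ limit, offset });
    all.push(...page);
    if (page.length < limit) return all; // Assumption: a short page is the last one.
  }
}
```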

## 0.2.58

- Updated to parity with Claude Code v2.1.58

## 0.2.56

- Updated to parity with Claude Code v2.1.56

## 0.2.55

- Updated to parity with Claude Code v2.1.55

## 0.2.54

- Updated to parity with Claude Code v2.1.54

## 0.2.53

- Added `listSessions()` for discovering and listing past sessions with light metadata

## 0.2.52

- Updated to parity with Claude Code v2.1.52

## 0.2.51

- Updated to parity with Claude Code v2.1.51
- Fixed SDK crashing with `ReferenceError` when used inside compiled Bun binaries (`bun build --compile`)
- Fixed unbounded memory growth in long-running SDK sessions caused by message UUID tracking never evicting old entries
- Fixed local slash command output not being returned to SDK clients
- Added `task_progress` events for real-time background agent progress reporting with cumulative usage metrics, tool counts, and duration
- Fixed `session.close()` in the v2 session API killing the subprocess before it could persist session data, which broke `resumeSession()`
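
One common way to keep UUID tracking bounded is first-in, first-out eviction. This is a sketch of that general technique, not the SDK's fix; `BoundedIdSet` and its capacity are hypothetical.

```typescript
// Hypothetical bounded set; relies on Set preserving insertion order.
class BoundedIdSet {
  private readonly ids = new Set<string>();
  private readonly capacity: number;

  constructor(capacity: number) {
    this.capacity = capacity;
  }

  // Returns true if the ID was new, false if it is still being tracked.
  add(id: string): boolean {
    if (this.ids.has(id)) return false;
    this.ids.add(id);
    if (this.ids.size > this.capacity) {
      // The first value in iteration order is the oldest entry.
      const oldest = this.ids.values().next().value as string;
      this.ids.delete(oldest);
    }
    return true;
  }

  get size(): number {
    return this.ids.size;
  }
}
```

The trade-off is that an evicted ID counts as new if it reappears, so the capacity has to exceed the window in which duplicates can arrive.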

## 0.2.50

- Updated to parity with Claude Code v2.1.50

## 0.2.49

- Updated to parity with Claude Code v2.1.49
- SDK model info now includes `supportsEffort`, `supportedEffortLevels`, and `supportsAdaptiveThinking` fields so consumers can discover model capabilities
- Permission suggestions are now populated when safety checks trigger an ask response, enabling SDK consumers to display permission options
- Added `ConfigChange` hook event that fires when configuration files change during a session, enabling enterprise security auditing and optional blocking of settings changes

## 0.2.47

- Updated to parity with Claude Code v2.1.47
- Added `promptSuggestion()` method on `Query` to request prompt suggestions based on the current conversation context
- Added `tool_use_id` field to `task_notification` events for correlating task completions with originating tool calls

## 0.2.46

- Updated to parity with Claude Code v2.1.46

## 0.2.45

- Added support for Claude Sonnet 4.6
- Added `task_started` system message to the SDK stream, emitted when subagent tasks are registered
- Fixed `Session.stream()` returning prematurely when background subagents are still running, by holding back intermediate result messages until all tasks complete
- Improved memory usage for shell commands that produce large output — RSS no longer grows unboundedly with command output size

## 0.2.44

- Updated to parity with Claude Code v2.1.44

## 0.2.43

- Updated to parity with Claude Code v2.1.43

## 0.2.42

- Updated to parity with Claude Code v2.1.42

## 0.2.41

- Updated to parity with Claude Code v2.1.41

## 0.2.40

- Updated to parity with Claude Code v2.1.40

## 0.2.39

- Updated to parity with Claude Code v2.1.39

## 0.2.38

- Updated to parity with Claude Code v2.1.38

## 0.2.37

- Updated to parity with Claude Code v2.1.37

## 0.2.36

- Updated to parity with Claude Code v2.1.36

## 0.2.35

- Updated to parity with Claude Code v2.1.35

## 0.2.34

- Updated to parity with Claude Code v2.1.34

## 0.2.33

- Added `TeammateIdle` and `TaskCompleted` hook events with corresponding `TeammateIdleHookInput` and `TaskCompletedHookInput` types
- Added `sessionId` option to specify a custom UUID for conversations instead of auto-generated ones
- Updated to parity with Claude Code v2.1.33

## 0.2.32

- Updated to parity with Claude Code v2.1.32

## 0.2.31

- Added `stop_reason` field to `SDKResultSuccess` and `SDKResultError` to indicate why the model stopped generating

## 0.2.30

- Added `debug` and `debugFile` options for programmatic control of debug logging
- Added optional `pages` field to `FileReadToolInput` for reading specific PDF page ranges
- Added `parts` output type to `FileReadToolOutput` for page-extracted PDF results
- Fixed "(no content)" placeholder messages being included in SDK output

## 0.2.29

- Updated to parity with Claude Code v2.1.29

## 0.2.27

- Added optional `annotations` support to the `tool()` helper function for specifying MCP tool hints (`readOnlyHint`, `destructiveHint`, `openWorldHint`, `idempotentHint`)
- Fixed `mcpServerStatus()` omitting tools from SDK and dynamically added MCP servers
- Updated to parity with Claude Code v2.1.27
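
A minimal sketch of an `annotations` value and of how a caller might read it. The local type and `mayBeDestructive` helper are hypothetical, and the fallback values assume the MCP defaults (`readOnlyHint` false, `destructiveHint` true).

```typescript
// Local stand-in for the annotation shape; all four hints are assumed optional booleans.
interface ToolHints {
  readOnlyHint?: boolean;
  destructiveHint?: boolean;
  openWorldHint?: boolean;
  idempotentHint?: boolean;
}

// Example hints for a hypothetical tool that only reads local data.
const lookupHints: ToolHints = { readOnlyHint: true, openWorldHint: false };

// Hypothetical helper: a tool counts as destructive unless it is read-only
// or explicitly sets `destructiveHint` to false.
function mayBeDestructive(hints: ToolHints): boolean {
  if (hints.readOnlyHint ?? false) return false;
  return hints.destructiveHint ?? true;
}
```

These values are hints about a tool's behavior, so they are best treated as advisory rather than as an enforcement mechanism.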

## 0.2.25

- Updated to parity with Claude Code v2.1.25

## 0.2.23

- Fixed structured output validation errors not being reported correctly
- Updated to parity with Claude Code v2.1.23

## 0.2.22

- Fixed structured outputs to handle empty assistant messages
- Updated to parity with Claude Code v2.1.22

## 0.2.21

- Added `config`, `scope`, and `tools` fields to `McpServerStatus` for richer server introspection
- Added `reconnectMcpServer()` and `toggleMcpServer()` methods for managing MCP server connections
- Added `disabled` status to `McpServerStatus`
- Fixed `PermissionRequest` hooks not being executed in SDK mode (e.g., VS Code extension)
- Updated to parity with Claude Code v2.1.21
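
A minimal sketch of combining `mcpServerStatus()` with `reconnectMcpServer()`. The method signatures, the `name` field, and the `'failed'` status value are assumptions; the interfaces and `reconnectFailed` are hypothetical stand-ins.

```typescript
// Assumed subset of `McpServerStatus`.
interface ServerStatus {
  name: string;
  status: string; // assumed to include 'failed' and 'disabled'
}

// Assumed signatures for the two methods used here.
interface McpControls {
  mcpServerStatus(): Promise<ServerStatus[]>;
  reconnectMcpServer(serverName: string): Promise<void>;
}

// Hypothetical helper: reconnects failed servers and leaves disabled ones alone.
async function reconnectFailed(controls: McpControls): Promise<string[]> {
  const servers = await controls.mcpServerStatus();
  const failed = servers.filter((s) => s.status === 'failed').map((s) => s.name);
  for (const serverName of failed) {
    await controls.reconnectMcpServer(serverName);
  }
  return failed;
}
```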

## 0.2.20

- Added support for loading `CLAUDE.md` files from directories specified via the `additionalDirectories` option (requires setting `CLAUDE_CODE_ADDITIONAL_DIRECTORIES_CLAUDE_MD=1` in the `env` option)
- Added `CLAUDE_CODE_ENABLE_TASKS` env var; set it to `true` to opt into the new task system
- Updated to parity with Claude Code v2.1.20
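
A minimal sketch of enabling both settings through the `env` option. The helper name is hypothetical, and `additionalDirectories` is assumed to take an array of paths.

```typescript
type EnvMap = Record<string, string | undefined>;

// Hypothetical helper: keeps the caller's variables and adds the two opt-in flags.
function sharedDirectoryOptions(dirs: string[], baseEnv: EnvMap) {
  const env: EnvMap = {
    ...baseEnv,
    CLAUDE_CODE_ADDITIONAL_DIRECTORIES_CLAUDE_MD: '1',
    CLAUDE_CODE_ENABLE_TASKS: 'true',
  };
  // Assumption: `additionalDirectories` accepts an array of paths.
  return { additionalDirectories: dirs, env };
}
```

Passing `process.env` as `baseEnv` keeps variables such as `PATH` in the resulting `env` object.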

## 0.2.19

- Added `CLAUDE_CODE_ENABLE_TASKS` env var; set it to `true` to opt into the new task system

## 0.2.17

- Updated to parity with Claude Code v2.1.17

## 0.2.16

- Updated to parity with Claude Code v2.1.16

## 0.2.15

- Added notification hook support
- Added `close()` method to the `Query` interface for forcefully terminating running queries
- Updated to parity with Claude Code v2.1.15
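
A minimal sketch of using `close()` to enforce a deadline. It assumes a query is async-iterable and that `close()` takes no arguments and ends the iteration; `ClosableQuery` and `collectWithDeadline` are hypothetical.

```typescript
// Assumed subset of the `Query` interface.
interface ClosableQuery<T> extends AsyncIterable<T> {
  close(): void;
}

// Hypothetical helper: collects messages, calling close() if the deadline passes.
async function collectWithDeadline<T>(running: ClosableQuery<T>, ms: number): Promise<T[]> {
  const timer = setTimeout(() => running.close(), ms);
  const messages: T[] = [];
  try {
    for await (const message of running) messages.push(message);
  } finally {
    // Cancel the timer if the query ends or throws before the deadline.
    clearTimeout(timer);
  }
  return messages;
}
```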

## 0.2.14

- Updated to parity with Claude Code v2.1.14

## 0.2.12

- Updated to parity with Claude Code v2.1.12

## 0.2.11

- Updated to parity with Claude Code v2.1.11

## 0.2.10

- Added `skills` and `maxTurns` configuration options to custom agent definitions
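
A minimal sketch of an agent definition that uses both options. The `description` and `prompt` fields, the value types, and the agent and skill names are assumptions made for illustration.

```typescript
// Assumption: `agents` maps an agent name to its definition.
const agentOptions = {
  agents: {
    reviewer: {
      description: 'Reviews changed files', // assumed field
      prompt: 'Review the diff and list concrete problems.', // assumed field
      skills: ['style-guide'], // hypothetical skill name
      maxTurns: 5, // assumed to cap the number of turns this agent may take
    },
  },
};
```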

## 0.2.9

- Updated to parity with Claude Code v2.1.9

## 0.2.8

- Updated to parity with Claude Code v2.1.8

## 0.2.7

- Updated to parity with Claude Code v2.1.7

## 0.2.6

- Updated to parity with Claude Code v2.1.6
- Added `claudeCodeVersion` field to `package.json` for programmatically determining the compatible CLI version
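
A minimal sketch of reading the field from the text of the SDK's `package.json`, assuming it is a top-level string. `readCliVersion` is a hypothetical helper.

```typescript
// Hypothetical helper: returns undefined when the field is missing or not a string.
function readCliVersion(packageJsonText: string): string | undefined {
  const pkg = JSON.parse(packageJsonText) as { claudeCodeVersion?: unknown };
  return typeof pkg.claudeCodeVersion === 'string' ? pkg.claudeCodeVersion : undefined;
}
```

Returning `undefined` covers releases older than 0.2.6, which do not have the field.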

## 0.2.5

- Updated to parity with Claude Code v2.1.5

## 0.2.4

- Updated to parity with Claude Code v2.1.4

## 0.2.3

- Updated to parity with Claude Code v2.1.3

## 0.2.0 (2026-01-07)

- Added `error` field to `McpServerStatus` for failed MCP server connections
- Updated to parity with Claude Code v2.1.0

## 0.1.77 (2026-01-05)

- Updated to parity with Claude Code v2.0.78

## 0.1.75

- Updated to parity with Claude Code v2.0.75

## 0.1.74

- Updated to parity with Claude Code v2.0.74

## 0.1.73

- Fixed a bug where `Stop` hooks would not run consistently due to a `Stream closed` error
- Updated to parity with Claude Code v2.0.73

## 0.1.72

- Fixed `/context` command not respecting custom system prompts
- Fixed non-streaming single-turn queries to close immediately on the first result instead of waiting for the inactivity timeout
- Renamed the v2 session API method `receive()` to `stream()` for consistency with Anthropic SDK patterns
- Updated to parity with Claude Code v2.0.72

## 0.1.71

- Added zod `^4.0.0` as a peer dependency option in addition to zod `^3.24.1`
- Added support for the `AskUserQuestion` tool. If you use the `tools` option, enable it by including `'AskUserQuestion'` in the list
- Fixed a visible console window appearing when spawning the Claude subprocess on Windows
- Fixed the spawn message being sent to the stderr callback (anthropics/claude-agent-sdk-typescript#45)
- Updated to parity with Claude Code v2.0.71
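
A minimal sketch of an allowlist that keeps `AskUserQuestion` available. The other tools in the list and the variable name are illustrative choices.

```typescript
// With an explicit allowlist, AskUserQuestion must be listed to be enabled.
// 'Read' and 'Edit' are example entries.
const interactiveOptions = {
  tools: ['Read', 'Edit', 'AskUserQuestion'],
};
```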

## 0.1.69

- Updated to parity with Claude Code v2.0.69

## 0.1.68

- Fixed a bug where disallowed MCP tools were visible to the model
- Updated to parity with Claude Code v2.0.68

## 0.1.67

- Updated to parity with Claude Code v2.0.67

## 0.1.66

- Fixed project MCP servers from `.mcp.json` not being available when `settingSources` includes `project`
- Updated to parity with Claude Code v2.0.66

## 0.1.65

- Updated to parity with Claude Code v2.0.66

## 0.1.64

- Fixed issues where SDK MCP servers, hooks, or `canUseTool` callbacks could fail when stdin was closed too early after the first result
- Updated to parity with Claude Code v2.0.64

## 0.1.63

- Updated to parity with Claude Code v2.0.63

## 0.1.61

- Updated to parity with Claude Code v2.0.61

## 0.1.60

- Updated to parity with Claude Code v2.0.60

## 0.1.59

- Updated to parity with Claude Code v2.0.59

## 0.1.58

- Updated to parity with Claude Code v2.0.58
- Added `betas` option to enable beta features. Currently supports `'context-1m-2025-08-07'` for a 1M-token context window on Sonnet 4/4.5. See https://platform.claude.com/docs/en/api/beta-headers for more details.
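
A minimal sketch of opting into the larger context window, assuming `betas` takes an array of beta identifiers. The variable name is hypothetical.

```typescript
// Assumption: `betas` is an array of strings passed with the other options.
const longContextOptions = {
  betas: ['context-1m-2025-08-07'],
};
```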

## 0.1.57

- Updated to parity with Claude Code v2.0.57
- Added `tools` option to specify the exact set of built-in tools available to the agent. Use `tools: ['Bash', 'Read', 'Edit']` for a strict allowlist, `tools: []` to disable all built-in tools, or `tools: { type: 'preset', preset: 'claude_code' }` for all default tools. Omitting this option preserves existing behavior where all built-in tools are available (and can be filtered with `disallowedTools`).
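
A minimal sketch of the three `tools` forms next to the filtering alternative. The `ToolsOption` type and variable names are hypothetical, and `disallowedTools` is assumed to take an array of tool names.

```typescript
// Hypothetical local type covering the forms listed in this release.
type ToolsOption = string[] | { type: 'preset'; preset: 'claude_code' };

// Strict allowlist: only these built-in tools are available.
const strictTools: ToolsOption = ['Bash', 'Read', 'Edit'];

// Empty list: all built-in tools are disabled.
const noTools: ToolsOption = [];

// Preset: all default tools are available.
const presetTools: ToolsOption = { type: 'preset', preset: 'claude_code' };

// Omitting `tools` keeps every built-in tool; the array shape here is assumed.
const filteredOptions = { disallowedTools: ['Bash'] };
```

An allowlist stays fixed when new built-in tools are added, while a `disallowedTools` filter only removes the tools it names.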

## 0.1.56

- Updated to parity with Claude Code v2.0.56

## 0.1.55

- Updated to parity with Claude Code v2.0.55

## 0.1.54

- Updated to parity with Claude Code v2.0.54
- Added experimental v2 session APIs (`unstable_v2_createSession`, `unstable_v2_resumeSession`, `unstable_v2_prompt`) for simpler multi-turn conversations
- Fixed a bug where the `ExitPlanMode` tool input was empty

## 0.1.53

- Updated to parity with Claude Code v2.0.53

## 0.1.52

- Updated to parity with Claude Code v2.0.52

## 0.1.51

- Updated to parity with Claude Code v2.0.51
- Added support for Opus 4.5! https://www.anthropic.com/news/claude-opus-4-5

## 0.1.50

- Updated to parity with Claude Code v2.0.50

## 0.1.49

- Updated to parity with Claude Code v2.0.49

## 0.1.47

- Updated to parity with Claude Code v2.0.47
- Added `error` field to some messages

## 0.1.46

- Updated to parity with Claude Code v2.0.46

## 0.1.45

- Added support for Microsoft Foundry! See https://code.claude.com/docs/en/azure-ai-foundry
- Added support for structured outputs. Agents can now return validated JSON matching your schema. See https://platform.claude.com/docs/en/agent-sdk/structured-outputs.
- Updated to parity with Claude Code v2.0.45
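
A minimal sketch of requesting schema-shaped output. The `outputFormat` name comes from later entries in this changelog; the `{ type: 'json_schema', schema }` shape is an assumption, and the schema itself is hypothetical.

```typescript
// Hypothetical JSON Schema describing the desired reply.
const summarySchema = {
  type: 'object',
  properties: {
    title: { type: 'string' },
    issues: { type: 'array', items: { type: 'string' } },
  },
  required: ['title', 'issues'],
};

// Assumption: `outputFormat` wraps the schema with a 'json_schema' type tag.
const structuredOptions = {
  outputFormat: { type: 'json_schema', schema: summarySchema },
};
```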

## 0.1.44

- Updated to parity with Claude Code v2.0.44

## 0.1.43

- Updated to parity with Claude Code v2.0.43

## 0.1.42

- Updated to parity with Claude Code v2.0.42

## 0.1.39

- Updated to parity with Claude Code v2.0.41

## 0.1.37

- Updated to parity with Claude Code v2.0.37

## 0.1.36

- Updated to parity with Claude Code v2.0.36

## 0.1.35

- Updated to parity with Claude Code v2.0.35

## 0.1.34

- Updated to parity with Claude Code v2.0.34

## 0.1.33

- Updated to parity with Claude Code v2.0.33

## 0.1.31

- Updated to parity with Claude Code v2.0.32

## 0.1.30

- Added `--max-budget-usd` flag
- Fixed a bug where hooks sometimes failed in stream mode
- Updated to parity with Claude Code v2.0.31

## 0.1.29

- Updated to parity with Claude Code v2.0.29

## 0.1.28

- Updated to parity with Claude Code v2.0.28
- Fixed a bug where custom tools were timing out after 30 seconds instead of respecting `MCP_TOOL_TIMEOUT` (anthropics/claude-agent-sdk-typescript#42)
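
A minimal sketch of raising the limit for slow custom tools, assuming `MCP_TOOL_TIMEOUT` is read in milliseconds and can be set through the `env` option. The helper name is hypothetical.

```typescript
type ToolEnv = Record<string, string | undefined>;

// Hypothetical helper. Assumption: MCP_TOOL_TIMEOUT is expressed in milliseconds.
function withToolTimeout(baseEnv: ToolEnv, seconds: number): { env: ToolEnv } {
  return { env: { ...baseEnv, MCP_TOOL_TIMEOUT: String(seconds * 1000) } };
}
```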

## 0.1.27

- Updated to parity with Claude Code v2.0.27
- Added `plugins` field to `Options`

## 0.1.26

- Updated to parity with Claude Code v2.0.26

## 0.1.25

- Updated to parity with Claude Code v2.0.25
- Fixed a bug where project-level skills were not loading when the `'project'` settings source was specified
- Added `skills` field to `SDKSystemMessage` listing the available skills
- Fixed a bug where some exported types were not importing correctly (anthropics/claude-agent-sdk-typescript#39)

## 0.1.22

- Updated to parity with Claude Code v2.0.22

## 0.1.21

- Updated to parity with Claude Code v2.0.21

## 0.1.20

- Updated to parity with Claude Code v2.0.20

## 0.1.19

- Updated to parity with Claude Code v2.0.19

## 0.1.17

- Updated to parity with Claude Code v2.0.18

## 0.1.16

- Updated to parity with Claude Code v2.0.17

## 0.1.15

- Updated to parity with Claude Code v2.0.15
- Updated the `env` type so it no longer uses Bun's `Dict` type
- Improved startup performance when using multiple SDK MCP servers

## 0.1.14

- Updated to parity with Claude Code v2.0.14

## 0.1.13

- Updated to parity with Claude Code v2.0.13

## 0.1.12

- Updated to parity with Claude Code v2.0.12
- Increased SDK MCP channel closure timeout to 60s, addressing anthropics/claude-agent-sdk-typescript#15

## 0.1.11

- Updated to parity with Claude Code v2.0.11

## 0.1.10

- Updated to parity with Claude Code v2.0.10
- Added zod `^3.24.1` as a peer dependency

## 0.1.9

- Fixed a bug where the system prompt was sometimes not set correctly (anthropics/claude-agent-sdk-typescript#8)

## 0.1.3

- Updated to parity with Claude Code v2.0.1

## 0.1.0

- **Merged prompt options**: The `customSystemPrompt` and `appendSystemPrompt` fields have been merged into a single `systemPrompt` field for simpler configuration
- **No default system prompt**: The Claude Code system prompt is no longer included by default, giving you full control over agent behavior. To use the Claude Code system prompt, request it explicitly through the `systemPrompt` field
- **No filesystem settings by default**: Settings files (`settings.json`, `CLAUDE.md`), slash commands, and subagents are no longer loaded automatically. This ensures SDK applications have predictable behavior independent of local filesystem configurations
- **Explicit settings control**: Use the new `settingSources` field to specify which settings locations to load: `["user", "project", "local"]`
- **Programmatic subagents**: Subagents can now be defined inline in code using the `agents` option, enabling dynamic agent creation without filesystem dependencies. [Learn more](https://platform.claude.com/docs/en/agent-sdk/subagents)
- **Session forking**: Resume sessions with the new `forkSession` option to branch conversations and explore different approaches from the same starting point. [Learn more](https://platform.claude.com/docs/en/agent-sdk/sessions)
- **Granular settings control**: The `settingSources` option gives you fine-grained control over which filesystem settings to load, improving isolation for CI/CD, testing, and production deployments
- Comprehensive documentation is now available in the [API Guide](https://platform.claude.com/docs/en/agent-sdk/overview)
- New guides for [Custom Tools](https://platform.claude.com/docs/en/agent-sdk/custom-tools), [Permissions](https://platform.claude.com/docs/en/agent-sdk/permissions), [Session Management](https://platform.claude.com/docs/en/agent-sdk/sessions), and more
- Complete [TypeScript API reference](https://platform.claude.com/docs/en/agent-sdk/typescript)
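
A minimal sketch of option sets for the 0.1.0 changes: one that opts back into the Claude Code prompt and filesystem settings, one that stays isolated, and one that forks a session. The preset shape for `systemPrompt`, the `resume` option, and the boolean type of `forkSession` are assumptions; the prompt text and session ID are hypothetical.

```typescript
// Opt back into the Claude Code prompt and all three settings locations.
const claudeCodeLikeOptions = {
  systemPrompt: { type: 'preset', preset: 'claude_code' }, // assumed preset shape
  settingSources: ['user', 'project', 'local'],
};

// Isolated setup for CI/CD or tests: custom prompt, no `settingSources`,
// so no filesystem settings are loaded.
const isolatedOptions = {
  systemPrompt: 'You review pull requests.', // hypothetical prompt
};

// Branch from an earlier conversation.
const forkOptions = {
  resume: 'existing-session-id', // assumed option name, hypothetical ID
  forkSession: true, // assumed to be a boolean
};
```

Listing only `'project'` in `settingSources` is a middle ground that loads project settings while leaving out user and local ones.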
