# CLAUDE.md

Guidance for Claude Code and other coding agents working in this repository.

## Security hardening for GitHub Actions

Workflow jobs in this repository that call Claude run with three protections.
Keep them when you add or edit a workflow.

1. **Egress-firewall runner.** The job has `runs-on: ubuntu-24.04-firewall`,
   a GitHub-hosted runner that filters the job's outbound network traffic. Do
   not move a job that calls Claude to another runner.
2. **Network allow list.** `.github/egress-firewall.yaml` lists the hosts
   those jobs may reach, besides any that GitHub's firewall allows by default.
   Keep `mode: enforce`: it is what makes the firewall block every other host.
   Follow the instructions in that file's header when you add a host.
3. **Auto permission mode.** Every step that runs the Claude Code action
   (`uses: anthropics/claude-code-action`, or a local action with a
   `claude_args` input) passes `--permission-mode auto` in `claude_args`. In
   this mode, a tool call that needs permission and is not covered by the
   allowed tools runs only if Claude Code's safety review approves it. Allow
   only the tools the job
   needs, and keep any `--disallowedTools` list a step has. Use `claude-opus-4-6`
   or a newer model: on an older one Claude Code falls back to its default
   permission mode.
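
A minimal sketch of a job that meets protections 1 and 3. The workflow name,
trigger, job id, prompt, tool lists, and `@v1`/`@v4` action versions are
assumptions for illustration. Authentication is left out, so copy it from an
existing workflow in this repository.

```yaml
name: example-claude-review # hypothetical name

on: pull_request # assumed trigger

permissions:
  contents: read # assumed minimum; your job and its auth may need more scopes

jobs:
  review: # hypothetical job id
    runs-on: ubuntu-24.04-firewall # protection 1: egress-firewall runner
    steps:
      - uses: actions/checkout@v4 # assumed version
      - uses: anthropics/claude-code-action@v1 # assumed version
        with:
          # Authentication inputs omitted.
          prompt: Summarize the changes in this pull request. # hypothetical
          # Protection 3: auto mode on a model that supports it.
          # The two tool lists are hypothetical examples.
          claude_args: |
            --permission-mode auto
            --model claude-opus-4-6
            --allowedTools "Read,Grep,Glob"
            --disallowedTools "WebFetch"
```

Protection 2 does not appear in the workflow itself: any extra host the job
needs goes in `.github/egress-firewall.yaml`.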

`.github/workflows/workflow-hardening.yml` checks every job that runs the Claude
Code action or mentions `ANTHROPIC_FEDERATION_RULE_ID`, and fails when one of
them breaks protection 1 or 3. It also fails when the allow list is missing, is
empty, is not set to `mode: enforce`, or names a host containing `*`. It cannot
detect a job that calls Claude another way, so check new workflows by hand too.
If a job cannot meet protection 1 or 3, add it, with the reason, to the matching
exemption table in
`.github/scripts/check_workflow_hardening.py`. A job in `EXEMPT_FROM_AUTO_MODE`
must set no permission mode at all. Do not skip or weaken the check.
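
As a sketch of that last rule, a job listed in `EXEMPT_FROM_AUTO_MODE` might
look like the fragment here. The job id, prompt, tool list, and `@v1` version
are assumptions, and authentication is left out.

```yaml
jobs:
  exempt-example: # hypothetical job id, listed in EXEMPT_FROM_AUTO_MODE
    # Exempt from protection 3 only, so protection 1 still applies.
    runs-on: ubuntu-24.04-firewall
    steps:
      - uses: anthropics/claude-code-action@v1 # assumed version
        with:
          # Authentication inputs omitted.
          prompt: List the workflow files in this repository. # hypothetical
          # No --permission-mode flag of any value. Tool list is hypothetical.
          claude_args: |
            --allowedTools "Glob"
```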

Keep each workflow's `permissions:` block minimal, and never print tokens or
environment variables in workflow logs.
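
A minimal sketch of both habits, assuming a job that only reads the repository.
The workflow name, job id, and the `EXAMPLE_API_TOKEN` secret are hypothetical.

```yaml
name: example-minimal-permissions # hypothetical name

on: workflow_dispatch # assumed trigger

# Once any scope is listed here, scopes left out get no access.
permissions:
  contents: read

jobs:
  check-token: # hypothetical job id
    runs-on: ubuntu-24.04-firewall
    steps:
      - name: Confirm the token is set
        env:
          API_TOKEN: ${{ secrets.EXAMPLE_API_TOKEN }} # hypothetical secret
        run: |
          # Report only whether the token is present, never its value.
          if [ -z "$API_TOKEN" ]; then
            echo "API_TOKEN is not set" >&2
            exit 1
          fi
          echo "API_TOKEN is set"
```

Commands such as `env`, `printenv`, and `set -x` can write values to the log,
so leave them out of steps that handle secrets.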
