# Claude Agent SDK

![Node.js 18+](https://img.shields.io/badge/Node.js-18%2B-brightgreen?style=flat-square) [![npm]](https://www.npmjs.com/package/@anthropic-ai/claude-agent-sdk)

[npm]: https://img.shields.io/npm/v/@anthropic-ai/claude-agent-sdk.svg?style=flat-square

The Claude Agent SDK lets you programmatically build AI agents with Claude Code's capabilities. Use it to create autonomous agents that can understand codebases, edit files, run commands, and execute complex workflows.

**Learn more in the [official documentation](https://docs.claude.com/en/api/agent-sdk/overview)**.

## Get started

Install the Claude Agent SDK:

```sh
npm install @anthropic-ai/claude-agent-sdk
```
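As a starting point once the package is installed, here is a minimal sketch of reading an agent's final answer from a stream of messages. It assumes the SDK exports a `query({ prompt })` function that yields messages asynchronously and that a successful run ends with a message of type `result` and subtype `success`. The `AgentMessage` type and the `collectResult` helper are hypothetical names introduced for illustration; check the official documentation for the exact message types.

```typescript
// Hypothetical, simplified message shape: only the fields this sketch reads.
// Assumption: the SDK's real message types carry these fields, among others.
interface AgentMessage {
  type: string;
  subtype?: string;
  result?: string;
}

// Hypothetical helper: read the stream until the result message arrives,
// then return its text. Intermediate messages are skipped.
async function collectResult(
  messages: AsyncIterable<AgentMessage>,
): Promise<string> {
  for await (const message of messages) {
    if (message.type !== "result") {
      continue;
    }
    if (message.subtype === "success" && message.result !== undefined) {
      return message.result;
    }
    // A result message without a successful payload is treated as a failure.
    throw new Error(`Agent run ended with subtype: ${message.subtype}`);
  }
  throw new Error("Stream ended without a result message");
}

// Usage with the SDK (assumes the `query` export and configured credentials):
//   import { query } from "@anthropic-ai/claude-agent-sdk";
//   const answer = await collectResult(query({ prompt: "Summarize this repo" }));
//   console.log(answer);
```

Because the helper accepts any async iterable, you can exercise it with a stubbed stream in tests without making API calls.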

## Migrating from the Claude Code SDK

The Claude Code SDK has been renamed to the Claude Agent SDK. See the [migration guide](https://docs.claude.com/en/docs/claude-code/sdk/migration-guide) for details on breaking changes.
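One mechanical part of the migration is updating import paths. The sketch below is a plain text substitution, assuming your code previously imported from `@anthropic-ai/claude-code`; the `migrateImports` helper is a hypothetical name introduced for illustration.

```typescript
// Assumption: the old package name is "@anthropic-ai/claude-code".
// The backreference requires the closing quote to match the opening one,
// so subpath imports and similarly prefixed package names are left alone.
const OLD_SPECIFIER = /(["'])@anthropic-ai\/claude-code\1/g;

// Hypothetical helper: rewrite each quoted old package name to the new one,
// preserving the original quote style.
function migrateImports(source: string): string {
  return source.replace(OLD_SPECIFIER, "$1@anthropic-ai/claude-agent-sdk$1");
}

console.log(migrateImports('import * as sdk from "@anthropic-ai/claude-code";'));
// prints: import * as sdk from "@anthropic-ai/claude-agent-sdk";
```

This only renames module specifiers in source text. Update the dependency in `package.json` with `npm`, and handle the remaining breaking changes by following the migration guide.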

## Reporting bugs

We welcome your feedback. File a [GitHub issue](https://github.com/anthropics/claude-agent-sdk-typescript/issues) to report bugs or request features.

## Connect on Discord

Join the [Claude Developers Discord](https://anthropic.com/discord) to connect with other developers building with the Claude Agent SDK. Get help, share feedback, and discuss your projects with the community.

## Data collection, usage, and retention

When you use the Claude Agent SDK, we collect feedback, which includes usage data (such as code acceptances or rejections), associated conversation data, and user feedback submitted via the `/bug` command.

### How we use your data

See our [data usage policies](https://docs.anthropic.com/en/docs/claude-code/data-usage).

### Privacy safeguards

We have implemented several safeguards to protect your data, including limited retention periods for sensitive information, restricted access to user session data, and clear policies against using feedback for model training.

For full details, please review our [Commercial Terms of Service](https://www.anthropic.com/legal/commercial-terms) and [Privacy Policy](https://www.anthropic.com/legal/privacy).

## License and terms

Use of this SDK is governed by Anthropic's [Commercial Terms of Service](https://www.anthropic.com/legal/commercial-terms), including when you use it to power products and services that you make available to your own customers and end users, except to the extent a specific component or dependency is covered by a different license as indicated in that component's LICENSE file.

